# Ask Claude in the admin portal
Source: https://claude.com/docs/government/ask-claude

Ask Claude answers administrators' questions in the Claude for Government admin portal. See what it reads, what is kept, and how it drafts a support case.

> **Who this is for:** Organization owners, tenant administrators, and reviewers who assess what Ask Claude reads.

Ask Claude is a panel in the admin portal where you ask Claude about Claude for Government and about your own deployment, such as what a setting does or which members are near a usage limit. Claude can read parts of your deployment but can't change anything. Questions you ask in this panel don't use your organization's credits.

The **Ask Claude** button is at the top of the [organization admin](/docs/government/org-admin/overview) and [tenant](/docs/government/tenant-admin/overview) views. If you don't see the button, or you want Ask Claude turned off for your agency, contact your Anthropic representative.

## Draft a support case

When **Draft a support case** appears under an answer, click it to have Claude write a case for Anthropic support. Ask Claude doesn't send the draft to support. To send it, click **Copy and open Support** and paste the draft into Anthropic's support chat, which is outside the Claude for Government FedRAMP High boundary.

The draft can include what Claude read from the portal, with `[email address]` in place of each email address that you didn't type.
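
As a rough illustration of that rule, here is a minimal sketch in Python, not the service's implementation. The `mask_draft` function, the simplified email pattern, the case-insensitive comparison, and the sample addresses are all assumptions made for this example. Only the `[email address]` placeholder comes from the product.

```python
import re

# Assumption: a simplified email pattern, for illustration only.
EMAIL = re.compile(r"[A-Za-z0-9._%+-]+@[A-Za-z0-9-]+(?:\.[A-Za-z0-9-]+)+")


def mask_draft(draft: str, typed_text: str) -> str:
    """Hypothetical helper: keep addresses you typed and mask all others."""
    # Assumption: addresses are compared without regard to case.
    typed = {address.lower() for address in EMAIL.findall(typed_text)}

    def replace(match):
        address = match.group(0)
        return address if address.lower() in typed else "[email address]"

    return EMAIL.sub(replace, draft)


# Hypothetical question and draft.
question = "Why can't pat@agency.example sign in?"
draft = "pat@agency.example can't sign in. The owner is lee@agency.example."
print(mask_draft(draft, question))
# pat@agency.example can't sign in. The owner is [email address].
```

In this sketch, the address from the question stays in the draft, and the address that came from the portal is masked.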

## What Ask Claude reads

Claude answers from Anthropic's documentation and from your deployment's data:

* **For every administrator**: Claude is given your role and the open organization's name and saved settings with every question. When a question calls for more, Claude reads that organization's members and their access, seat tiers and their names, seats, usage, limits, credits, and [**Readiness**](/docs/government/org-admin/readiness) steps.
* **For tenant administrators, in either view**: Claude is also given your organizations' names, the tenant's saved settings, and other organizations' settings where they differ from the tenant's. It can read the same data for any of your organizations, usage totals across them (deactivated ones included), and summaries of the tenant's **Identity and access**, **Seats**, **Billing**, **Readiness**, and **Admins** pages. Those summaries include the names of billing accounts.
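
The two roles can be modeled as a base scope that tenant administrators extend. This minimal sketch separates what comes with every question from what Claude reads on demand, and shows one way to pick out settings that differ from the tenant's. The function names, category labels, and setting names are hypothetical and don't reflect the service's internals.

```python
def ask_claude_scope(is_tenant_admin: bool) -> dict:
    """Hypothetical helper: list data categories by how Claude gets them."""
    # Given with every question, for every administrator.
    given = {"role", "open_org_name", "open_org_settings"}
    # Read only when a question calls for more.
    on_demand = {
        "members_and_access", "seat_tiers", "seats", "usage",
        "limits", "credits", "readiness_steps",
    }
    if is_tenant_admin:
        given |= {"org_names", "tenant_settings", "differing_org_settings"}
        on_demand |= {"other_org_data", "usage_totals", "tenant_page_summaries"}
    return {"given": given, "on_demand": on_demand}


def differing_settings(tenant: dict, org: dict) -> dict:
    """Hypothetical helper: keep only org settings that differ from the tenant's."""
    return {
        name: value
        for name, value in org.items()
        if name not in tenant or tenant[name] != value
    }


# Hypothetical setting names and values.
tenant_settings = {"setting_a": True, "setting_b": False}
org_settings = {"setting_a": True, "setting_b": True}
print(differing_settings(tenant_settings, org_settings))  # {'setting_b': True}
```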

These limits apply to every question:

* A question can't point Claude at an organization that you don't administer, or at another tenant.
* Claude isn't given email addresses. The service replaces each one, including any that you type, with a stand-in, and shows you the real address in the answer. Other text that you type, such as a name or an address spelled out in words, is sent as typed.
* For a list or free text that you type into a setting, Claude is given how much is saved, such as "2 hosts", but not the saved values.
* Claude isn't given tokens, keys, or values that the portal masks.
* While the [**Organization Analytics connector**](/docs/government/config/settings#organization-analytics-connector) setting is off and [locked](/docs/government/config/overview#locks) at the tenant level, Claude isn't given usage or credit reports, though it can still tell that a limit has been reached. If the setting is off but not locked, Claude can still read those reports.
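
Three of these limits can be sketched in code: the email stand-ins, the count that replaces a saved list, and the condition on usage and credit reports. This is a minimal sketch of the described behavior, not the service's code. The class and function names, the email pattern, the `[[email-1]]` stand-in format, and the sample values are assumptions.

```python
import re

# Assumption: a simplified email pattern, for illustration only.
EMAIL = re.compile(r"[A-Za-z0-9._%+-]+@[A-Za-z0-9-]+(?:\.[A-Za-z0-9-]+)+")


class StandIns:
    """Hypothetical helper: swap addresses for stand-ins and back again."""

    def __init__(self):
        self._stand_in_for = {}

    def hide(self, text: str) -> str:
        def replace(match):
            # Assumption: the stand-in format. A repeated address reuses its stand-in.
            new = f"[[email-{len(self._stand_in_for) + 1}]]"
            return self._stand_in_for.setdefault(match.group(0), new)

        return EMAIL.sub(replace, text)

    def reveal(self, text: str) -> str:
        # Restore each real address before the answer is shown.
        for address, stand_in in self._stand_in_for.items():
            text = text.replace(stand_in, address)
        return text


def summarize_list(values: list, noun: str) -> str:
    """Hypothetical helper: report how many values are saved, not the values."""
    count = len(values)
    return f"{count} {noun}" if count == 1 else f"{count} {noun}s"


def can_read_reports(connector_on: bool, locked_at_tenant: bool) -> bool:
    """Hypothetical helper: reports are withheld only when off and locked."""
    return connector_on or not locked_at_tenant


stand_ins = StandIns()
print(stand_ins.hide("Is pat@agency.example near a limit?"))
# Is [[email-1]] near a limit?
print(stand_ins.reveal("[[email-1]] has reached a limit."))
# pat@agency.example has reached a limit.
print(summarize_list(["a.example", "b.example"], "host"))  # 2 hosts
print(can_read_reports(connector_on=False, locked_at_tenant=False))  # True
```

A pattern like this one only matches text shaped like an email address, so an address spelled out in words passes through `hide` unchanged.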

## Where questions go and what is kept

Each question in Ask Claude, with the conversation so far and what Claude reads for it, goes to a model endpoint inside the Claude for Government FedRAMP High boundary. Anthropic chooses the model. The models that your seat tiers allow don't limit that choice.

The Claude for Government service records who asked, when, which kinds of data Claude read, and counts such as tokens used. It doesn't log or keep the questions, the answers, or the data that Claude read. For what Anthropic keeps from model requests, see [Data storage and retention](/docs/government/security/security-and-data-handling#data-storage-and-retention).
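
To picture the difference between what is recorded and what isn't, here is a minimal sketch of a metadata-only record. The `RequestRecord` type, its field names, the `record_request` function, and the sample values are hypothetical and aren't the service's log format.

```python
from dataclasses import dataclass
from datetime import datetime, timezone


@dataclass(frozen=True)
class RequestRecord:
    """Hypothetical record: it has no field for the question, answer, or data."""

    asked_by: str
    asked_at: datetime
    data_kinds: tuple
    tokens_used: int


def record_request(admin_id: str, data_read: dict, tokens_used: int) -> RequestRecord:
    """Hypothetical helper: keep the kinds of data read and drop the contents."""
    return RequestRecord(
        asked_by=admin_id,
        asked_at=datetime.now(timezone.utc),
        data_kinds=tuple(sorted(data_read)),  # keys only, never the values
        tokens_used=tokens_used,
    )


# Hypothetical sample values.
record = record_request("admin-1", {"usage": [40, 95], "members": ["Pat"]}, 1200)
print(record.data_kinds)  # ('members', 'usage')
```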

Your browser tab holds the conversation until you reload the page or click **Start over**.