# Claude for Government changelog
Source: https://claude.com/docs/government/changelog

Release notes for Claude for Government

For changes to the apps themselves, see the [Claude Desktop changelog](/docs/cowork/changelog), its [configuration changelog](/docs/third-party/claude-desktop/configuration-changelog), and the [Claude Code changelog](https://code.claude.com/docs/en/changelog).

**2026.12.22.1**

* Added [warnings](/docs/government/account/usage#usage-limit-warnings) in Chat, Cowork, and Code when a member nears their 5-hour or 7-day usage limit, on Claude Desktop 19.56994.0 or later.

**2026.12.16.1**

* (breaking) Changed some names in the [CSV exports](/docs/government/org-admin/analytics#csv-exports) of an organization's **Analytics** page. In the **Credit burndown** file, `spend_usd` is now `account_spend_usd`. In `export_info.csv`, `credit_from` and `credit_to` are now `credit_burndown_from` and `credit_burndown_to`. The **Credit top-ups** download now has one date in its file name instead of a range.
* Changed the **Credit top-ups** export so that it is no longer limited to the last 30 or 90 days.
* Removed empty credit files from the **Download** menu and its ZIP archive on an organization's **Analytics** page.
* Changed the credit burndown and days remaining on an organization's **Analytics** page to count the spend of all active organizations on its billing account.
* Fixed the **Credit burndown** and **Credit top-ups** downloads coming out empty for tenant administrators when organizations share a billing account.
* Added a [**Breakdown**](/docs/government/org-admin/analytics#breakdown-by-member-product-or-model) tab, in beta, to an organization's **Analytics** page, which shows usage and estimated spend by member, product, or model for up to 31 days at a time.
* Fixed one cause of large chats failing on slow connections.
* Fixed several Admin Console messages that showed internal error text, such as when you remove a routing rule that someone else already removed.
* Changed the tenant portal's **Analytics** page to show one table at a time, which you choose under **Group by**.
* Added usage and estimated spend by member and by day to the tenant portal's [**Analytics**](/docs/government/tenant-admin/analytics) page, for ranges of up to 31 days.
* Changed the organization selector on the tenant portal's **Analytics** page to take effect when you click **Apply**. It no longer selects all of a billing account's organizations in one step.
* Added [tenant usage keys](/docs/government/tenant-admin/usage-keys), in beta, which let a script read usage and estimated cost across organizations in your tenant through the Analytics API, as one total or by organization. These keys require the new [**Tenant usage keys**](/docs/government/config/settings#tenant-usage-keys) setting, which is off by default.
* Changed the name of the tenant portal's **Compliance API keys** page to **Admin API keys** where tenant usage keys are available. You now choose what each new key there can read.
* Added an **Allow for this task** option to approvals for the [Microsoft 365 connector](/docs/government/connectors/microsoft-365) in Chat and Cowork outside Auto mode, on Claude Desktop 19.28495.0 or later. It lets Claude take the same kind of action, such as deleting files, for the rest of the task without asking again. Claude still asks each time before it sends email or Teams messages, or changes calendar events or automatic replies.
* Changed [**Inline visualizations**](/docs/government/config/settings#inline-visualizations) to also cover the charts that Claude draws in Code on macOS and Linux, starting with Claude Desktop 19.28495.0.
* Changed Chat and Cowork to run a safety check on shell commands even when Auto mode is off, on Claude Desktop 19.28495.0 or later. Claude skips a command that the check flags.
* Improved the Admin Console's lists of seat tiers and directory groups. Long dropdowns now have a search box, and the tiers and groups that your organization uses come first. On the [**Tiers**](/docs/government/org-admin/seat-tiers) page, a switch below the list shows the tiers that your organization has no seats on.
* Improved sending large chats on slow connections with Claude Code 2.1.340 or later, except where it is set up to use a web proxy or custom certificates.

**2026.12.11.2**

* Fixed the connector wizard wrongly saying, during [tool discovery](/docs/government/connectors/overview#tool-discovery), that the sign-in window had closed when you were still signing in.

**2026.12.11.1**

* Added a view of the lines and words that change in [**Organization instructions**](/docs/government/config/settings#organization-instructions) on the **Config** page, shown while you edit and in [**Preview impact**](/docs/government/config/overview#previewing-impact).
* Added a warning to [**Preview routing**](/docs/government/tenant-admin/identity-and-access#preview-routing) on the tenant portal's **Identity and access** page when an address has no active synced user for provisioning rules to match.
* Added **Input tokens** and **Output tokens** columns to the tables on the tenant portal's **Analytics** page.

**2026.12.09.1**

* Added the [**Inline visualizations**](/docs/government/config/settings#inline-visualizations) setting under **Config > Product availability**, off by default. It lets Claude draw charts, diagrams, and question forms. Claude Desktop 18.57950 and earlier versions don't draw them.
* Added [**SharePoint lists and page publishing** and **Sharing links**](/docs/government/connectors/microsoft-365#optional-tools) to the **Microsoft 365** card under **Config > Integrations**, off by default. Claude Desktop 18.57950 and earlier versions don't have these tools.
* Changed the Claude for Government service to record the Claude Desktop version, operating system, and installer type that each member runs, and to count them by organization. It also counts the names, but not the values, of any device settings that the app reports.
* Fixed a new [Admin API key](/docs/government/org-admin/admin-api-keys#create-a-key) disappearing when a tenant administrator chose another organization in a second browser tab.
* Fixed the **Final value** column hiding the setting names under [**Compare config across levels**](/docs/government/config/overview#comparing-settings-across-levels) at high zoom, in narrow windows, and with long banner text.

**2026.12.07.1**

* Added [**Ask Claude**](/docs/government/ask-claude) to the Admin Console, where administrators can ask Claude about settings, members, usage, and credits, and have it draft a support case.
* Added each member's **Joined** date and a **Newest** sort to an organization's **Users** page, and a **New members** count and daily chart to its **Analytics** page.
* Changed the **Add plugins** dialog to ask before an upload removes plugins, and to say why it can't upload a dropped folder or a file that changed after you chose it.
* Changed the **Plugins** card to show when an organization has its own copy of a tenant's plugin, or its own settings for it.
* Changed the Admin Console's message for an expired session to offer **Sign in again**, which opens sign-in in a new tab, so the page keeps what you typed.
* Changed open Admin Console tabs to reload after a different account signs in on the same browser.

**2026.12.04.1**

* Added the **Keep awake**, **Sharing files open in other apps**, and **Screenshots of the screen and other apps** settings under [**Config > Product availability**](/docs/government/config/settings#product-availability), on by default. Turn them off to stop Claude Desktop from keeping computers awake (2.7032.0 or later), or from offering other apps' files and screenshots in Quick Entry, the message box that opens over other apps on Mac (3.6556.1 or later).
* Changed new organizations to start with the [Claude for Government Web import](/docs/government/desktop/import) turned on in tenants that already use it, unless the tenant's members came from more than one organization in the web app. If members aren't offered the import, ask Anthropic to turn it on.
* Changed the tenant portal's **Analytics** page to show the last 30 days of usage when you open it from the menu.
* Fixed connector widgets (the interactive pages that some connectors show) failing to use tools made only for them. The Admin Console now marks these tools **Widget tool** under [**Tool policy**](/docs/government/connectors/overview#tool-policy) when it discovers them. While a marked tool is switched on, widgets can use it without asking members. Tools you saved earlier aren't marked, so widgets still can't use them. To let a widget use one, remove its row from **Tool policy**, since widgets can use any tool that isn't listed there.
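
The rule for tools made only for widgets can be sketched as a small decision function. This is an illustration of the cases described above, not the product's code. `PolicyRow`, `widget_can_use`, and the tool names are hypothetical, and it covers only rows that are switched on.

```python
from dataclasses import dataclass


@dataclass
class PolicyRow:
    """Hypothetical model of one switched-on row under Tool policy."""

    marked_widget_tool: bool  # shown as "Widget tool" after discovery


def widget_can_use(tool: str, policy: dict) -> bool:
    """Return whether a widget can use a tool made only for widgets."""
    row = policy.get(tool)
    if row is None:
        # Widgets can use any tool that isn't listed.
        return True
    # Rows saved earlier aren't marked, so they stay unavailable to widgets.
    return row.marked_widget_tool


# Hypothetical tool names.
policy = {
    "refresh_panel": PolicyRow(marked_widget_tool=True),
    "load_rows": PolicyRow(marked_widget_tool=False),
}
```

Under this model, removing the `load_rows` row is what makes that tool available to its widget.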

**2026.12.02.1**

* (breaking) Changed the **Plugins** card to refuse more files in a [skill that you add on its own](/docs/government/config/plugins-and-connectors#distribute-skills): files with more kinds of invisible text, or with a carriage return that has no line feed after it, as in old Mac line endings. Skills you already added stay as they are.
* Changed browser sign-in for the Admin Console and account pages. After this release, anyone with an older browser session signs in again once, and a tenant administrator who had switched to another organization selects it again once.
* Added a warning on the [**Group mappings**](/docs/government/org-admin/provisioning#group-to-seat-tier) page when you map a group to a seat tier that has fewer free seats than the group has members.
* Added warnings on the **Config** page when a [**Telemetry endpoint**](/docs/government/config/settings#telemetry-endpoint) ends in `/v1/logs`, `/v1/metrics`, or `/v1/traces`, or when an [**Allowed workspace folders**](/docs/government/config/settings#allowed-workspace-folders) entry doesn't start with `~`, `/`, a drive letter, or a folder variable such as `%OneDrive%`. The value still saves, and values saved earlier show the warning too.
* Added an [**Analytics**](/docs/government/tenant-admin/analytics) page, in beta, to the tenant portal that shows usage for every organization in the tenant and estimated spend on self-managed seat tiers, with totals for the organizations you select and CSV downloads.
* Changed the default page size of the [Analytics API](/docs/government/org-admin/analytics-api). A request that sends no `limit` now gets up to 1,000 rows a page instead of 20.
* Changed the **Finish** step of the tenant setup wizard to name the organizations with steps left.
* Changed the **Tiers** and **Users** pages to show a self-managed seat tier's spend limits in full, such as \$1,250 in place of \$1.3K.
* Changed the confirmation for revoking an API key to show the key's last four characters.
* Changed the **Connectors** card to ask for the headers again when you change the server URL of a connector that uses **Header (shared secret)**.
* Fixed the **Add connector** dialog turning tools you had switched off back on when it discovered tools again.
* Fixed the tenant **Config** page saying that organizations can override time limits and product switches that they can only tighten or turn off.
* Fixed the tenant **Config** page saying that organizations can override **Compliance API** and **Let organizations manage their own seat tiers**, which only the tenant can set.
* Fixed the **Add connector** and **Add plugins** dialogs hiding why a button was unavailable.
* Fixed the **Config** page cutting off group names, opening a different section when you chose a group, and refusing a **Telemetry endpoint** pasted with a space.
* Fixed the **Products** step of the setup wizards showing a product as on after you switched it on, although your tenant kept it off. The step now says when your tenant or Anthropic locked a product or turned it off.
* Fixed **Refresh** on the tenant **Readiness** page not updating an organization's open checklist.
* Fixed typed single sign-on values being lost when you switched between the **OIDC** and **SAML** tabs.
* Fixed a **Page not found** error when you switched organizations on a seat tier's page. The **Tiers** list now opens.
* Fixed **Download** on the **Analytics** page saving the previous time window's figures while a new window was loading.
* Fixed the **Analytics** page hiding its time windows after a failed load.
* Fixed the **Users** page showing old rows after you cleared a search or filter.
* Fixed a new API key missing from its list when you left the page without clicking **Done** and went back.
* Fixed an organization's **Billing** page saying it spends from a shared billing account when it has only Anthropic-managed seat tiers.
* Fixed several sections of the Admin Console, such as **Plugins** and **Connectors**, offering **Try again** after your session ended. They now say to reload the page.
* Fixed a held key sending the same change more than once in the Admin Console. Holding an arrow key on a reorder handle now moves the item one place.
* Fixed the Tab key sometimes returning to the button you pressed just after a save.
* Fixed screen readers in Chrome and Edge reaching the page behind the confirmation dialog after a **Move** choice on the **Identity and access** page.
* Fixed the [Analytics API](/docs/government/org-admin/analytics-api) and [Compliance API](/docs/government/org-admin/compliance-api) returning a server error for a time that falls outside the years 0001 to 9999 in UTC. They now return `400`.
* Fixed long lists on the **User email addresses** page losing the separator you chose after you opened a list and went back.
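
The line-ending rule for skills and the two **Config** page warnings can be approximated locally before you upload or save. This is a minimal sketch: the function names are hypothetical, it doesn't cover the invisible-text check, and it assumes a drive letter looks like `C:` and a folder variable looks like `%Name%`.

```python
import re

# A carriage return with no line feed after it, as in old Mac line endings.
LONE_CR = re.compile(rb"\r(?!\n)")

SIGNAL_SUFFIXES = ("/v1/logs", "/v1/metrics", "/v1/traces")

# Assumption: a drive letter is one letter and a colon; a variable is %Name%.
FOLDER_START = re.compile(r"~|/|[A-Za-z]:|%[^%]+%")


def has_lone_cr(data: bytes) -> bool:
    """Return True if the file contains a carriage return with no line feed."""
    return LONE_CR.search(data) is not None


def fix_lone_cr(data: bytes) -> bytes:
    """Replace each lone carriage return with a line feed; CRLF pairs are kept."""
    # Assumption: data is ASCII or UTF-8 text, not a binary file.
    return LONE_CR.sub(b"\n", data)


def endpoint_warns(url: str) -> bool:
    """Return True if a telemetry endpoint ends in one of the flagged paths."""
    return url.endswith(SIGNAL_SUFFIXES)


def folder_warns(entry: str) -> bool:
    """Return True if a workspace folder entry lacks an accepted start."""
    return FOLDER_START.match(entry) is None
```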

**2026.11.30.1**

* Fixed many Admin Console pages showing an error page, and losing what you typed, when a save failed or got no clear answer.
* Fixed Admin Console dialogs sending their action when a key or click landed as they closed, including just after **Cancel**.
* Fixed the **Config** page showing some saved settings as in effect when no app receives them. They now show **Not in effect**, and what members get doesn't change.
* Fixed Admin Console tables that scroll sideways cutting off a number at their edge. In Chrome and Edge, the number now appears once you scroll it fully into view.
* Fixed the **Add plugins** dialog losing keyboard focus between steps and screen readers skipping its warnings.
* Fixed one cause of occasional errors from the [Analytics API](/docs/government/org-admin/analytics-api) and [Compliance API](/docs/government/org-admin/compliance-api) that went away on a retry.

**2026.11.24.1**

* (breaking) Changed the old Compliance API address of Claude for Government Web to return a `410` error in place of an empty list of events. If your SIEM or log tool still calls it, move the tool to the current [Compliance API](/docs/government/org-admin/compliance-api) with a new key.
* (breaking) Changed [**Block automatic updates**](/docs/government/config/settings#block-automatic-updates) to also cover the Claude Code command-line tool, in organizations whose **Config** page has a **Claude Code** section. Where the setting is on, `claude update` and `claude install` now install nothing, so [distribute new versions with a package manager](/docs/government/deploy-claude-code/configure).
* (breaking) Changed the Claude Code command-line tool for organizations whose **Config** page has no **Claude Code** section. After sign-in, it no longer contacts `api.anthropic.com` before it fetches a web page. It also stops running [helper commands such as `proxyAuthHelper`](/docs/government/deploy-claude-code/configure#things-to-know), and ignores keys such as `permissions.defaultMode`, `modelPicker`, and `policyHelper` in your devices' managed settings.
* Changed the default [**Session idle timeout**](/docs/government/config/settings#session-idle-timeout) from 24 hours to 12 hours. An existing tenant that was on the default keeps 24 hours as a saved value until an administrator changes it or selects **Reset to default**, which now gives 12 hours. The Compliance API shows that saved value as a change by Anthropic.
* Added a [warning before a browser session ends](/docs/government/account/sessions#how-long-sessions-last) in the Admin Console and account pages, with a **Stay signed in** button when the idle timeout is near. Signing in again now returns you to the same page.
* Changed the **Config** page to show the Design and Slides settings together in a new **Artifact types** group, under **Product availability**.
* Added [**Block nonessential services**](/docs/government/config/settings), a **Config** page setting that is off by default: when it is on, Claude Desktop goes without optional features such as connector widgets, connector and website icons, and some file previews.
* Added [skill uploads](/docs/government/config/plugins-and-connectors) to the **Plugins** card: an administrator can add one skill from a `.skill` file or a zip of its folder.
* Added **Deactivate** and **Reactivate** to the menu on each card of the [**Users**](/docs/government/org-admin/users#deactivated-users) page, for accounts that your directory doesn't manage.
* Added [emails from Anthropic](/docs/government/tenant-admin/admins) to administrators about service incidents and product updates, with **Claude for Government** as the sender.
* Added emails to [tenant administrators](/docs/government/tenant-admin/admins) when directory sync (SCIM) changes the address of a tenant administrator or Primary Owner, or turns a tenant administrator's account off or on.
* Added a **Needs replacing** mark on the [**Identity and access**](/docs/government/tenant-admin/identity-and-access#connect-your-directory) page for SCIM tokens whose creator is no longer an active tenant administrator.
* Changed the [**User email addresses**](/docs/government/org-admin/users#copy-user-email-addresses) page for an organization or tenant with more than 5,000 addresses: long lists now have an **Open** link to a plain text page in place of **Copy** buttons.
* Changed several refused sign-ins that showed raw error text in the browser: each now shows a page, or the sign-in form with a message, that says what to do next.
* Changed a setting that Claude for Government sends to Claude Desktop 7.37095.0 or later, so an app that is open during this release may ask once for a restart.
* Improved keyboard use of the Admin Console: keyboard focus is easier to see. In Windows contrast themes, the console also shows which option, tab, or menu row is selected and whether a switch is on, and text boxes on the sign-in pages show focus.
* Improved two messages in the Admin Console: a setup step that waits on Anthropic now says how to follow up, and the **Seats** page points to the **Billing** page when a seat tier is full.
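
A log collector that used to get an empty list from the old Compliance API address can treat `410` as a permanent condition rather than retrying it. This is a minimal sketch using the Python standard library; `fetch_events` and `EndpointRetired` are hypothetical names, and it assumes the caller builds the request, including its address and key, and that a successful response is JSON.

```python
import json
import urllib.error
import urllib.request


class EndpointRetired(RuntimeError):
    """Hypothetical error raised when the address answers 410."""


def fetch_events(request, opener=urllib.request.urlopen):
    """Return the decoded response, or fail loudly on a retired address."""
    try:
        with opener(request) as response:
            # Assumption: a successful response body is JSON.
            return json.load(response)
    except urllib.error.HTTPError as error:
        if error.code == 410:
            # Retrying won't help, so surface a message an operator can act on.
            raise EndpointRetired(
                "Move this tool to the current Compliance API with a new key."
            ) from error
        # Leave every other HTTP error to the caller.
        raise
```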

**2026.11.19.1**

* (breaking) Changed the [Compliance API](/docs/government/org-admin/compliance-api#query-parameters) to honor the `order` parameter, which it ignored before. With `order=asc`, events come oldest first and `after_id` pages toward newer events. A value other than `asc` or `desc` returns a `400`.
* (breaking) Removed a few undocumented admin routes. The Admin Console and the documented APIs work as before. If a script that calls an undocumented route stops working, contact your Anthropic representative.
* Fixed two problems with project files in the import from Claude for Government Web: some files with the same or similar names were left out, and Claude couldn't open some Word and PDF documents. In imports from now on, a file with a clashing name gets a number, such as `notes-2.md`, and a document that the web app kept only as text arrives as a text file, such as `Policy.docx.txt`.
* Fixed **This page couldn't load** for administrators of a tenant that has no organization yet: they now see the tenant portal.
* Fixed members being told that a model isn't available to them when Claude for Government briefly couldn't check their seat tier: they now get a temporary error that their app retries.
* Fixed lists on the **Config** page adding a removed entry back on **Save changes** when its text was still in the entry box.
* Fixed a held Enter key on a **Remove** button removing several entries from Claude Code's connector, plugin source, and hook lists on the **Config** page.
* Fixed Compliance API requests failing with `cursor not found` when `before_id` or `after_id` names an event that is no longer stored or is outside the request's time range.
* Fixed the confirmation for a sign-in rule change wrongly saying that moving people revokes their API keys. [Admin API keys](/docs/government/org-admin/admin-api-keys) aren't tied to the person who created them, so they keep working.
* Changed connecting single sign-on for the first time: your tenant now needs at least one tenant administrator whose address is at a verified domain. Once single sign-on is connected, the last such administrator can't be removed.
* Changed [emailed sign-in links](/docs/government/tenant-admin/identity-and-access#emailed-sign-in-link) for agencies that are new to Claude for Government: verifying your first domain no longer cuts off the administrator who is setting the tenant up.
* Changed the subject of the sign-in link email to end with your tenant's name.
* Changed the tenant portal's **Admins** page: tenant administrators can now make any active member a tenant administrator without first making them an Owner.
* Removed the [lock](/docs/government/config/overview#locks) option from an organization's group settings on the **Config** page, except on the **Allowed connectors**, **Approved plugin sources**, and **Blocked plugin sources** lists. Values and locks that you already saved stay as they are, and you can still remove a saved lock.
* Added a limit on plugin uploads sent at the same time: past it, an upload is refused right away and can be tried again.
* Changed the [Compliance API](/docs/government/org-admin/compliance-api) so that a request no longer needs a lower time bound: without one, it covers the 30 days the API serves.
* Added a way to [add a tenant administrator by email address](/docs/government/tenant-admin/admins#adding-a-tenant-administrator) until single sign-on is connected.
* Added an email that tells a tenant's administrators when one of them adds or removes a tenant administrator.
* Added limits on how often tenant administrators can be added or removed: past a limit, nothing changes and the **Admins** page says when to try again.
* Added a warning, before you remove someone's Primary Owner role, that routing rules can then move them to another organization.
* Added diagonal lines to output tokens in the **Token usage** chart on the **Analytics** page, so that input and output tokens can be told apart without relying on color.
* Improved the [**Readiness**](/docs/government/org-admin/readiness) page: each step under **Also review** now says why it is listed. The page also flags a product whose settings leave members nothing to use and a seat tier whose members have no model to pick.
* Improved search on the **Config** page: it also finds a setting by its choices and by related terms.
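
With `order=asc`, a client can read Compliance API events oldest first and resume from where the previous page left off. This is a minimal sketch: `order` and `after_id` come from the notes above, while `events_oldest_first` and `fetch_page` are hypothetical. To continue, pass the `last_id` value from the previous response as `after_id`.

```python
from typing import Callable, Optional


def events_oldest_first(
    fetch_page: Callable[[dict], dict],
    after_id: Optional[str] = None,
) -> dict:
    """Return one page of events oldest first, starting after after_id if it is given."""
    params = {"order": "asc"}
    if after_id is not None:
        # With order=asc, after_id pages toward newer events.
        params["after_id"] = after_id
    # fetch_page is a hypothetical callable that sends the request.
    return fetch_page(params)
```

Sending `order` on every request keeps the paging direction explicit instead of relying on the default.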

**2026.11.17.1**

* (breaking) Changed the Code tab in Claude Desktop to require [version 3.1623.4](/docs/cowork/changelog#v3-1623-4) or later: on an older version, members see **This version of Claude Desktop is too old for the Code tab** until they update the app. Chat and Cowork aren't affected.
* Changed the longest **Session idle timeout** that a tenant administrator can set from 96 hours to 28 days (40,320 minutes): a value above 96 hours that is already saved now takes effect, up to 28 days.
* Changed the tenant portal's **Seats** page and an organization's **Billing** page to show the most seats the organization can have on each seat tier.
* Changed the **Billing** page of an organization that uses another organization's billing account: only tenant administrators now see which organization owns the account.
* Added [**Export and import between computers**](/docs/government/config/settings#export-and-import-between-computers), a **Config** page setting that is off by default: it lets members [move their Claude Desktop data to another computer](/docs/government/desktop/import#move-your-data-to-another-computer) in a zip file, on [Claude Desktop 6.6395.0](/docs/cowork/changelog#v6-6395-0) or later.
* Added [**Design in Claude Desktop**](/docs/government/config/settings#design-in-claude-desktop) and [**Slides in Claude Desktop**](/docs/government/config/settings#slides-in-claude-desktop), in beta, two **Config** page settings that are off by default: they let members [make designs and slide decks with Claude](/docs/government/desktop/design-and-slides).
* Added a confirmation after you save, create, or delete a seat tier.
* Improved the error shown when an action needs an Owner of the organization: it now says so and suggests asking an Owner for help.
* Fixed the **Config** page silently dropping a list entry that was typed but not added, or a connector header line not written as `Name: Value`; it now stops and says what to correct.
* Fixed a held Backspace key removing several entries from a list on the **Config** page.
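
The effect of the new **Session idle timeout** maximum on a saved value can be worked out in minutes. This is a minimal sketch with hypothetical names: a saved value now takes effect up to the maximum.

```python
NEW_MAX_MINUTES = 28 * 24 * 60  # 28 days = 40,320 minutes


def effective_timeout(saved_minutes: int, max_minutes: int) -> int:
    """Hypothetical helper: the idle timeout that applies, in minutes."""
    # A saved value takes effect up to the maximum.
    return min(saved_minutes, max_minutes)


saved = 7 * 24 * 60  # a tenant that saved 7 days (10,080 minutes)
after = effective_timeout(saved, NEW_MAX_MINUTES)   # 10080
```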

**2026.11.13.1**

* Added a way for a Primary Owner or tenant administrator to make a member an Owner when group mappings make them a User. The Compliance API's `user.role_changed` activity then carries `owner_pinned: true`.
* Changed the **Users** page: Owners can't choose **Owner** where group mappings would undo it, and other role and seat tier choices that mappings may undo are marked.
* Changed Claude Desktop 4.16336.0 through 5.1231.2 to hide its notices about deprecated settings, including device profile settings, until the last day each setting works.
* Added a **Deactivated** badge on the tenant portal's **Admins** page for administrators whose accounts are deactivated.
* Added a confirmation before you withdraw a domain claim.
* Fixed members staying locked out after their organization was deactivated: if a provisioning rule places them in another organization, directory sync now moves them there and reactivates them.
* Fixed the spend caps and seats forms undoing another administrator's newer change when saved from a page opened earlier: the save now stops and asks you to reload.
* Fixed the import from Claude for Government Web failing on a very large project document: on Claude Desktop 4.29.0 or later, a document too large to import is left out, a "Not imported:" chat tells the member, and the Compliance API's `user.web_data_export_completed` activity counts it in `left_out_docs_too_large`.
* Fixed raw JSON showing when an app's sign-in link was opened again after sign-in: a page now says the link was already used.
* Fixed organization and member pickers showing only the last search's results when reopened, and **Verify now** showing an error for a domain that was already verified.
* Fixed an error when saving a seat tier whose name is only a number, such as 2026.
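
A review script could watch for the two Compliance API fields named in this release. This is a minimal sketch: the activity and field names come from the notes above, while `review_note` is hypothetical. The activity name is in the `type` field, and the other fields sit beside it at the top level.

```python
from typing import Optional


def review_note(activity: dict) -> Optional[str]:
    """Hypothetical helper: return a note if an activity needs a look, else None."""
    # The activity name is in "type" and fields are at the top level.
    kind = activity.get("type")
    if kind == "user.role_changed" and activity.get("owner_pinned") is True:
        return "Owner role set despite group mappings"
    if kind == "user.web_data_export_completed":
        # The field counts the documents that were left out.
        left_out = activity.get("left_out_docs_too_large")
        if left_out:
            return f"{left_out} document(s) too large to import"
    return None
```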

**2026.11.12.1**

* (breaking) Changed the directory sync (SCIM) `/Users` and `/Groups` lists to return at most 1,000 records per request, even when no `count` is sent.
* (breaking) Changed the gateway to require version 2.1.308 or later of the Claude Code command-line tool: members on an older version can't send messages until they update, except in sessions signed in through Claude Desktop.
* Changed who can create an [Admin API key](/docs/government/org-admin/admin-api-keys) that reads **Usage and cost reports**: any Owner or Primary Owner of the organization can, and so can a tenant administrator acting as an Owner there.
* Changed **Add organization** in the tenant portal: **Primary Owner email** is now optional, and tenant administrators who leave it blank manage the new organization themselves.
* Changed low-credit emails: for an organization with no Owner or Primary Owner, they now go to the tenant's administrators, and the Compliance API's `spend_alert.delivered` activity carries `recipient_scope: tenant_admins`.
* Added the ability for tenant administrators to change a Primary Owner's seat tier, unless the organization manages its own billing account. The Compliance API's `user.seat_tier_changed` activity carries `by_tenant_admin: true` when a tenant administrator who isn't one of the organization's Primary Owners makes the change.
* Added an email to tenant administrators when Anthropic staff add a tenant administrator, add a Primary Owner, or reactivate an organization.
* Changed the Compliance API and the Analytics API to answer a call to an address that doesn't exist with a `404` that names the right addresses.
* Improved the Analytics API's error message when `starting_at` or `ending_at` is a date without a time.
* Changed directory sync (SCIM) `/Users` responses to leave out `groups`; group membership and group mappings are unaffected.
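
A script that lists more than 1,000 SCIM records now has to page through them. This is a minimal sketch, assuming the lists follow standard SCIM 2.0 paging (`startIndex`, `count`, `totalResults`, and `Resources` from RFC 7644). `list_all` and `get_json` are hypothetical names.

```python
from typing import Callable, Iterator

MAX_PAGE = 1000  # most records that one request returns


def list_all(get_json: Callable[[str, dict], dict], path: str) -> Iterator[dict]:
    """Yield every record from a SCIM list such as /Users or /Groups."""
    # Assumption: standard SCIM paging, where startIndex is 1-based.
    start_index = 1
    while True:
        # get_json is a hypothetical callable that sends an authenticated GET.
        page = get_json(path, {"startIndex": start_index, "count": MAX_PAGE})
        resources = page.get("Resources", [])
        yield from resources
        # Advance by what came back, since a server may return fewer than count.
        start_index += len(resources)
        if not resources or start_index > page["totalResults"]:
            return
```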

**2026.11.10.2**

* Fixed the **Role** and **Seat tier** pickers on the **Users** page saving a new choice when you typed a character while the list was closed.
* Changed the organization admin portal's **Compliance API** page to [**Admin API keys**](/docs/government/org-admin/admin-api-keys): existing keys keep working, and keys created there now start with a different prefix.
* Updated single sign-on in the tenant portal: the confirmation before you change a connection now warns of more ways members can lose access, and the SAML form keeps the metadata and attribute names you entered when a save is refused.
* Improved the accessibility of the Admin Console for keyboard and screen reader users, and made chart legends on the **Analytics** page easier to read.
* Added fields to Compliance API activities. On `api_key.created`, `scopes` says what the key can read. On `api_key.revoked`, `api_key_id`, `name`, and `partial_key_hint` say which key it was. When Anthropic revokes a key, `reason` is `anthropic_revoke` and `detail` says why.
* Added the [Analytics API](/docs/government/org-admin/analytics-api), in beta, which returns an organization's usage and estimated cost down to each member, with names and email addresses. It is off until an Owner or tenant administrator turns on **Analytics API** under **Config > Admin Console**.
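
The new fields on `api_key.revoked` are enough to build a readable log line. This is a minimal sketch: the field names come from the notes above, while `describe_revocation` and the sample values are hypothetical. It assumes that the fields are at the top level of the activity.

```python
def describe_revocation(activity: dict) -> str:
    """Hypothetical helper: summarize an api_key.revoked activity in one line."""
    # Assumption: the fields are at the top level of the activity.
    line = "Key {name} ({api_key_id}, hint {partial_key_hint}) revoked".format(
        **activity
    )
    if activity.get("reason") == "anthropic_revoke":
        # detail says why Anthropic revoked the key.
        line += " by Anthropic: " + activity.get("detail", "no detail given")
    return line


# Hypothetical sample values.
summary = describe_revocation(
    {"api_key_id": "key-1", "name": "siem", "partial_key_hint": "abcd"}
)
```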

**2026.11.10.1**

* (breaking) Changed **Bypass-permissions mode** (**Config > Integrations**) to apply to Claude Desktop 1.46388.1 or later in every organization, not only those whose **Config** page has a **Claude Code** section. It is **Blocked** by default, so members it newly covers are asked to restart and can't use the mode until an administrator sets it to **Allowed**.
* (breaking) Changed the Admin Console to accept only plain numbers (`1000`, not `1e3`) in settings, seats, and seat tiers, and to show an error under a number that is out of range, even one saved earlier. An error on a saved number changes nothing for members.
* (breaking) Removed the `/gateway-api/bootstrap` address: a device whose `bootstrapUrl` ends in it now gets no settings, so use the [documented address](/docs/government/deploy-desktop/configure#the-bootstrap-address), which ends in `/gateway-api/user/bootstrap`.
* Changed the import from Claude for Government Web on Claude Desktop 4.29.0 or later: a chat or project too large to import is left out instead of failing the whole import, and a "Not imported:" chat tells the member to contact their administrator. The Compliance API's `user.web_data_export_completed` activity counts these in `left_out_conversations_and_projects_too_large`.
* Improved the reliability of the import from Claude for Government Web for members with many files or pasted texts; a member whose import stopped can run it again.
* Changed spend alerts (banner and email) to say how much credit is left instead of how much was used.
* Added a note beside the credit balance on the organization's **Billing** and **Analytics** pages that says, from 30 days before credit expires, how much expires and when.
* Fixed credit that expired unused showing as used on the **Billing** and **Analytics** pages and being counted as spend in spend alerts.
* Changed the **By product** table on the Analytics page and the Organization Analytics connector to count Claude Desktop's automatic chat titles and similar background requests under Claude Desktop, not Claude Code; earlier usage keeps its original product.
* Changed the Admin Console to tell screen readers which setup steps and Readiness items are complete or waiting.
* Changed the name Claude Desktop shows for its connection from "Gateway" to "Claude for Government", on Claude Desktop 2.2553.0 or later.
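
If you keep device values in scripts, the `bootstrapUrl` change in this release can be checked ahead of time. This is a minimal sketch: the function name is hypothetical.

```python
OLD_SUFFIX = "/gateway-api/bootstrap"       # removed address
NEW_SUFFIX = "/gateway-api/user/bootstrap"  # ending of the documented address


def fix_bootstrap_url(url: str) -> str:
    """Hypothetical helper: swap the removed ending, leave other URLs alone."""
    if url.endswith(OLD_SUFFIX):
        return url[: -len(OLD_SUFFIX)] + NEW_SUFFIX
    return url
```

Only the ending is rewritten, so compare the result with the documented address before deploying it.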

**2026.11.06.1**

* (breaking) Changed the gateway to answer chat and token-count requests with `429` and `Retry-After` when too many very large requests are in progress. Claude Code retries on its own.
* (breaking) Changed the Admin Console to limit requests other than plugin uploads to 1 MiB.
* (breaking) Changed the gateway API to answer `414` to a request whose URL is over 8 KiB or whose query string has more than 256 parameters: a longer `actor_ids[]` list on the Compliance API has to be split across requests.
* Changed the Admin Console to accept capital letters in connector names. Changing only the capitalization of a connector's name can reset members' tool choices for it and ask them to connect again. Compliance API connector events include a `display_name` field with the name as typed when it has capitals.
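
A client can stay under the `414` limits by splitting `actor_ids[]` across requests, and can honor `429` by waiting as long as `Retry-After` says. A minimal sketch; `batch_urls` and `retry_delay` are hypothetical names.

```python
from datetime import datetime, timezone
from email.utils import parsedate_to_datetime
from urllib.parse import urlencode

MAX_URL_BYTES = 8 * 1024  # a URL over 8 KiB returns 414
MAX_PARAMS = 256
MAX_ACTOR_IDS = 135  # when actor_ids[] is the only repeated filter


def batch_urls(base_url, actor_ids, extra=()):
    """Hypothetical helper: yield URLs that each stay within the limits."""
    fixed = list(extra)  # (name, value) pairs repeated on every request

    def build(ids):
        pairs = fixed + [("actor_ids[]", i) for i in ids]
        return base_url + "?" + urlencode(pairs)

    def fits(ids):
        return (len(ids) <= MAX_ACTOR_IDS
                and len(fixed) + len(ids) <= MAX_PARAMS
                and len(build(ids).encode()) <= MAX_URL_BYTES)

    batch = []
    for actor_id in actor_ids:
        if not fits([actor_id]):
            raise ValueError("a single ID does not fit in one request")
        if not fits(batch + [actor_id]):
            yield build(batch)  # flush the full batch, then start a new one
            batch = []
        batch.append(actor_id)
    if batch:
        yield build(batch)


def retry_delay(header, now=None):
    """Hypothetical helper: seconds to wait for a Retry-After value."""
    header = header.strip()
    if header.isdigit():  # HTTP allows a number of seconds...
        return float(header)
    now = now or datetime.now(timezone.utc)
    when = parsedate_to_datetime(header)  # ...or an HTTP date
    return max(0.0, (when - now).total_seconds())
```

When `actor_ids[]` is the only repeated filter, send at most 135 values in a request.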

**2026.11.05.1**

* (breaking) Changed what Claude Desktop opens for members who have **Chat in Claude Desktop**, **Cowork in Claude Desktop**, and **Code in Claude Desktop** all off and no **Claude Desktop home** chosen (**Separate settings** counts as none). Claude Desktop 1.52386.0 or later keeps Cowork on for them until November 9, 2026, 00:00 UTC (November 8 in US time zones, 7 PM Eastern). From then, they may be asked to restart, after which the app has nothing to open for them. Earlier versions keep Cowork on.
* Changed seating for new members. Group mappings now apply at first sign-in for members your directory has already synced with the same email address. If the mapped seat tier or the **New members start here** seat tier is full, a member who signs in gets no seat, and directory sync (SCIM) doesn't add or re-enable the member.
* Changed imports from Claude for Government Web into Claude Desktop to leave out uploaded files whose names end in `.wfm`, which a network filter may block: the chats and projects that held them still import, without those files.
* Added a notice to **Claude Desktop home** in the Admin Console: from November 10, 2026, on Claude Desktop 4.29.0 or later, turning off **Chat in Claude Desktop** or **Advanced file analysis in Chat** has no effect for members who have Cowork.
* Added **New members start here** to Anthropic-managed seat tiers: while it is on, new members who aren't in a mapped group start on that tier, or get no seat if it is full.
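
The seating rules in this release can be read as a short decision. This is a rough model, not the service's code: `seat_new_member`, its parameters, and the tier names are hypothetical, and it assumes a **New members start here** tier is set.

```python
import math


def seat_new_member(mapped_tier, start_here_tier, free_seats):
    """Hypothetical model: return the tier a new member gets, or None."""
    # A group mapping, when there is one, decides the tier.
    tier = mapped_tier if mapped_tier is not None else start_here_tier
    # A full tier means no seat; this sketch does not fall back to another tier.
    return tier if free_seats.get(tier, 0) > 0 else None


# Hypothetical tiers; math.inf stands for a tier with no seat limit.
free_seats = {"analyst": 0, "standard": 3, "open": math.inf}
```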

**2026.11.04.1**

* Changed the pages that follow the U.S. Government notice: a second click by a member who is already signed in, or a sign-in with no page to return to, now opens the member's start page in the Admin Console.
* Changed the Admin Console's confirmation for adding a group mapping. It now warns that when a group is first mapped to an Anthropic-managed seat tier, members already on that tier who are not in a mapped group may be moved to a different seat tier, and it gives the group's size as "this group has N members".
* Changed the API to end a long response when the client stops reading it for 30 seconds.

**2026.11.03.1**

* Fixed the most-used links to Claude for Government Web pages, such as saved chats, showing "Page not found" in the Admin Console: they now lead to the Admin Console's start page.
* Fixed the setup wizards' Seat tiers step for a tenant admin who belongs to no organization: it said Anthropic manages the organization's seat tiers even when the organization can edit them.
* (breaking) Changed the Admin Console's Group mappings page to refuse a seat tier that allows no models or has a \$0 spend limit, because the group's members could not have used Claude for Government; a mapping that already points at such a seat tier stays.
* Changed the minimum version of the Claude Code command-line tool that the gateway accepts to 2.1.274: members on an older version are asked to update before they can send messages.
* Changed how Claude Desktop and Claude Code connect to web search. Claude Desktop asks members who have web search on to relaunch once after this release, and after **Sign out everywhere**, a relaunch brings web search back. If a firewall or secure web gateway rule allows web search by URL path, add your Claude for Government address followed by `/gateway-api/mcp/web-search` to that rule.
* Changed active user counts on the Analytics page and in the Organization Analytics connector to count a member only when Claude answered at least one of their requests in the period: opening Claude Desktop without sending a message no longer counts, and past periods are counted the same way.
* Improved how quickly directory sync (SCIM) creates accounts for new members and restores members who return, in tenants with a large directory.
* Added a confirmation on the Config pages before a save turns off Chat, Advanced file analysis, or Cowork in Claude Desktop for members who have them.
* Added a confirmation before a save changes or replaces a connected identity provider on the tenant portal's Identity and access page and in the setup wizard.
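
The minimum Claude Code version, the web search path, and the active user definition in this release each reduce to a small check. A minimal sketch with hypothetical function names, assuming versions are dot-separated integers and that each request record is a `(member, answered)` pair.

```python
MIN_CLAUDE_CODE = (2, 1, 274)


def needs_update(version: str) -> bool:
    """Hypothetical helper; assumes a purely numeric version like '2.1.274'."""
    # Compare numbers, not strings: as text, '2.1.99' sorts after '2.1.274'.
    return tuple(int(part) for part in version.split(".")) < MIN_CLAUDE_CODE


def web_search_url(address: str) -> str:
    """Hypothetical helper: the URL to add to a path-based firewall rule."""
    return address.rstrip("/") + "/gateway-api/mcp/web-search"


def active_users(requests) -> int:
    """Hypothetical model: count members with at least one answered request."""
    return len({member for member, answered in requests if answered})
```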

**2026.11.02.3**

* Fixed **Reset usage limits** being refused for seven days after a member moved off an Anthropic-managed seat tier.
* Fixed two problems in the seat tier delete dialog: it refused a name with a doubled space when the name was typed as shown, and it closed on Escape or a click outside while the deletion was still running.
* Added confirmations in the Admin Console before saves that can change members' access or seat tiers: turning a product off, setting a \$0 spend cap, some seat tier changes, adding a group-to-seat-tier mapping or a provisioning rule for a directory group, and changing a directory group's priority.

**2026.11.02.2**

* Improved sign-in speed for existing members while a directory sync restores a deactivated member.

**2026.11.02.1**

* Removed browser access to Claude for Government Web, including its sign-in page and saved links to chats: your agency's Claude for Government address now opens the web portal.
* Updated directory sync: a seat tier or role that an admin set contrary to a group mapping usually returns to the mapped value sooner, except for a Primary Owner role. If the mapped seat tier has no free seat, the member stays on the tier the admin set, and a member waiting for a seat can take the seat they left.
* Improved how quickly changes to routing rules and group mappings take effect for members in tenants that sync a large directory with SCIM.

**2026.10.30.1**

* Changed **Claude Desktop home** under Config to ask in more cases before a save or a reset turns on Chat, Advanced file analysis, or Cowork.

**2026.10.28.1**

* Fixed directory sync not moving a member to another organization when one of their groups is mapped in that organization to a self-managed seat tier with no seat limit; members who were left behind move at the next directory sync that includes them.

**2026.10.23.2**

* Changed directory sync (SCIM) to use your directory group order when choosing a seat tier: a member in several mapped groups gets the tier of the highest group, so some members may change seat tier.
* Fixed new directory groups sometimes taking priority over existing ones: new groups now go to the bottom of the list.
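
To predict who may change seat tier, the two changes above can be modeled as a first-match lookup over the group order. A sketch only: the function, group, and tier names are hypothetical, and the list is assumed to run from highest to lowest priority.

```python
def tier_for(member_groups, group_order, mappings):
    """Hypothetical model: tier of the member's highest mapped group."""
    for group in group_order:  # assumption: highest priority first
        if group in member_groups and group in mappings:
            return mappings[group]
    return None  # the member is in no mapped group


def add_group(group_order, new_group):
    """New groups go to the bottom, below every existing group."""
    return group_order + [new_group]


# Hypothetical data: "pilot" is newly synced, so it ranks last.
order = add_group(["leads", "staff"], "pilot")
mappings = {"leads": "premium", "staff": "standard", "pilot": "trial"}
```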

**2026.10.23.1**

* Improved links and search on the Config page: the setting you open is outlined, and a link moves keyboard focus to it.

**2026.10.22.1**

* Added the **Check for updates on releases.claude.com** setting under Config > Compliance and telemetry for networks that block `api.anthropic.com`; it is off by default and needs Claude Desktop 1.26832.0 or later.

**2026.10.21.2**

* Changed directory sync (SCIM) so existing members can move to their provisioning rule's organization without signing in first; the move signs them out and resets their role and seat tier.

**2026.10.21.1**

* Fixed the tenant portal's Identity and access page looking as if SCIM had never been set up when its SCIM details couldn't load; it now says they couldn't load.
* (breaking) Changed **Claude Desktop home** for cases where a setting enforced at a higher level conflicts with the choice: members on Claude Desktop 1.52386.0 or later may lose Chat, Advanced file analysis, or Cowork after a required relaunch.
* Changed Claude Desktop for members who have **Chat in Claude Desktop** on, **Cowork in Claude Desktop** off, and no **Claude Desktop home** chosen: from November 9, 2026 (UTC), they may be asked to relaunch and then see the new home screen, still without Cowork.
* Changed the Code tab in Claude Desktop to ask the member before each command Claude runs in its Terminal panel, even in bypass-permissions or Auto mode, whenever **Blocked shell commands** lists at least one command.
* Improved directory sync (SCIM) so that one tenant's very large sync no longer holds up directory changes in other tenants.
* Added a **Chat only** choice to the **Claude Desktop home** setting on the Config pages, which gives members Chat without Advanced file analysis or Cowork; with this choice the new home screen shows on Claude Desktop 2.2553.0 or later.

**2026.10.18.1**

* Changed the scope bar dropdown on the Config pages to list **A directory group** before any group has synced.
* Changed the browser page at the end of app sign-in to tell a member with no seat that an administrator has to assign one.

**2026.10.14.2**

* Added **Callback port** and **Callback host** to the **OAuth (pre-registered app)** option for connectors under Config > Integrations, for sign-in providers that accept the redirect only on a registered port or host; the Compliance API records both.

**2026.10.14.1**

* Fixed sign-in sending some tenants' members to a page that does not exist when single sign-on had never been connected: sign-in now shows a message instead, and the tenant portal's Identity and access page shows single sign-on as Not configured.
* Fixed the seat tier form losing what was typed in Name and Sort order when a save was refused.
* Changed the Compliance API to return only the most recent 30 days of activity; requests reaching further back succeed and return only events from the last 30 days.
* Changed the error for a chat or token-count request that is over the single-request size limit: it is now a `413` `request_too_large` error whose "Request too large" message says to start a new conversation or send fewer or smaller attachments.
* Changed the tenant Config page to make a tenant admin choose whether organizations may set their own value the first time they set **Telemetry endpoint**, **Telemetry headers**, or **Connectors**; **Connectors** didn't offer this choice before.
* Added a **Default model** setting to seat tiers, with an **Always start with the default model** option that needs Claude Desktop 2.110.0 or later; seat tier create and update activities from the Compliance API include both settings.
* Added the **Scheduled tasks** setting under Config > Product availability, on by default; turning it off stops scheduled tasks in Cowork and Code on Claude Desktop 2.110.0 or later.
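
Because a Compliance API request that reaches past 30 days still succeeds, an export job may want to detect the gap itself. A minimal sketch with a hypothetical helper, assuming the window is a rolling 30 days ending at the time of the request.

```python
from datetime import datetime, timedelta, timezone

WINDOW = timedelta(days=30)  # assumption: rolling, measured back from now


def effective_start(requested_start, now=None):
    """Hypothetical helper: return (start actually covered, was it cut short)."""
    now = now or datetime.now(timezone.utc)
    earliest = now - WINDOW
    return max(requested_start, earliest), requested_start < earliest
```

A job that keeps a longer history would need to run more often than every 30 days so the flag stays false.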

**2026.10.07.1**

* Improved screen reader support for the seat tier picker on the Admin Console's Users page.
* Changed usage limits, spend caps, and usage pages to count requests with long prompts at the model's higher long-prompt price, where the model has one.
* Added the **Terminal panel tools** setting under Integrations, which lets Claude run commands in the Code tab's Terminal panel and open, list, or stop its tabs; it is on by default and off while **Shell commands** is off.
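
The long-prompt pricing change can be illustrated with a two-rate model. Everything numeric here is made up: the prices and threshold are placeholders, the names are hypothetical, and applying the higher rate to the whole prompt is an assumption.

```python
from dataclasses import dataclass
from decimal import Decimal
from typing import Optional


@dataclass(frozen=True)
class Price:
    """Hypothetical price record, in USD per million prompt tokens."""
    base: Decimal
    long: Optional[Decimal] = None  # None when a model has no higher price
    long_over: int = 0              # prompts above this size count as long


def prompt_cost(price: Price, tokens: int) -> Decimal:
    # Assumption: the higher rate covers every token of a long prompt.
    is_long = price.long is not None and tokens > price.long_over
    rate = price.long if is_long else price.base
    return rate * tokens / 1_000_000


# Placeholder values, not real prices.
tiered = Price(base=Decimal("2"), long=Decimal("4"), long_over=100_000)
flat = Price(base=Decimal("2"))
```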

**2026.10.02.1**

* Changed the tenant portal's Seats and Billing pages and its billing-account picker to list billing accounts A to Z by name.
* Added an **Open Claude Desktop** button to the Account tab of the web portal: it opens Claude Desktop on the member's computer, and shows for members who have a seat tier and have Claude Desktop turned on.

**2026.10.01.1**

* Added a **New members start here** option to self-managed seat tiers, so you can pick the tier new members start on.

**2026.09.30.1**

* Fixed the Config page describing an empty **Restart deadline for configuration changes** as 1 hour; an empty field uses Claude Desktop's default, which is 24 hours on up-to-date versions.
* Changed the Config page's Product availability rows to read "Coming soon" for a product Anthropic has not yet made available to your tenant, instead of showing a switch that could be turned on without effect.
* Changed Claude Desktop's Claude for Government Web import banner so that it can come back a few days after a member skips it, until they run the import or have skipped it a few times; this needs Claude Desktop 2.16120.0 or later.
* Improved the User email addresses pages in the organization portal and the tenant portal: a list of more than 450 addresses is shown in parts of up to 450, each with its own Copy button.
* Added the `People.Read`, `Team.ReadBasic.All`, and `Channel.ReadBasic.All` permissions to the Microsoft 365 connector's **Read access** list under Config > Integrations. They let Claude search for people and list a member's teams and channels, and they require Claude Desktop 1.32885.1 or later.

**2026.09.29.1**

* Changed directory sync so that a member who leaves a group mapped to a self-managed seat tier with no seat limit keeps that seat tier until another group's mapping or an admin moves them.
* Added the ability for tenant administrators to grant and remove the Primary Owner role in an organization that doesn't manage its own billing account.
* Added a **Copy user email addresses** button to the tenant portal's Organizations page: it opens a page where tenant admins can copy the email addresses of everyone in the tenant who has not been deactivated, all together or one organization at a time.
* Added **Move up**, **Move down**, **Move to top**, and **Move to bottom** to each sign-in rule, provisioning rule, and directory group row in the tenant portal, so they can be reordered without dragging.

**2026.09.25.1**

* Added the **Block reads outside workspace folders** setting under Sessions and access, which stops Claude's file tools in a Claude Desktop Code session from reading outside its project folder and the Allowed workspace folders.
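
The rule amounts to a folder containment check. A minimal sketch of one common way to do it, not Claude Desktop's implementation: `may_read` is a hypothetical name.

```python
from pathlib import Path


def may_read(target, project_folder, allowed_folders):
    """Hypothetical model: is target inside the project or an allowed folder?"""
    # This sketch takes relative targets from the project folder.
    # Path.resolve() follows symlinks and collapses '..'.
    path = (Path(project_folder) / target).resolve()
    roots = [Path(p).resolve() for p in (project_folder, *allowed_folders)]
    # is_relative_to compares whole path parts (Python 3.9 or later).
    return any(path.is_relative_to(root) for root in roots)
```

Comparing path parts instead of string prefixes keeps `/work/app-old` from passing as part of `/work/app`.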

**2026.09.24.2**

* Fixed the keyboard focus outline on scrollable tables in the Admin Console being hard to see.
* Improved Plugins, Connectors, and Analytics in the Admin Console so that a failed load shows one consistent notice with a Try again button.
* Added the **Show the Claude for Government Web import banner** setting under Config > Appearance: for organizations linked to Claude for Government Web, Claude Desktop 2.9939.2 or later shows members a banner inviting them to bring over their chats and projects.

**2026.09.24.1**

* Fixed the person search on the Compare config page so you can change or clear the person after picking one.
* Added **Role** and **Seat tier** filters to the Users page, so you can find an organization's Owners without paging through everyone.
* Added an email to a tenant's admins when Anthropic staff change the tenant's registered domains, listing the domains before and after the change.

**2026.09.22.1**

* Fixed members whose browser sign-in is refused, for example because their account was deactivated, seeing an "Invalid redirect uri" error instead of the page that explains why they can't sign in.
* Changed web sign-in for tenant administrators and Primary Owners: the **Choose sign-in** page is gone, **Email me a sign-in link** is now under the form where you enter your work email, and **Continue** takes you straight to single sign-on when your tenant has it set up.
* Changed sign-in for Claude Desktop: signing in right after another app sign-in in the same browser now goes through your identity provider, and you may be asked which account to use.
* Changed the model picker in Claude Desktop: a model that needs a newer version of the app no longer appears until the app is updated.
* Updated the device sign-in approval page to name the application that asked to sign in and to warn when the request came from a different network address than your browser.
* Updated the **Require approval for each command** and **Require approval for each fetch** help text on the Config page: with these settings off, Chat and Cowork fetch pages and run shell commands without asking. For Chat's shell commands, this behavior is new since Claude Desktop 2.110.0.
* Improved what a browser sign-in shows when it expires or is not completed: a page that says what happened and where to sign in again, instead of a line of error text.
* Improved how the Admin Console handles brief faults: a page, or part of one, that can't load now says so and offers a way to try again.
* Added a confirmation step before revoking a SCIM token, deleting a connector, or removing a group mapping in the Admin Console.
* Added the **Let members add their own connectors** setting under Config > Integrations at the tenant, organization, and group levels, off by default; turning it on lets members add connectors of their own in Claude Desktop.
* Added a **Copy user email addresses** button to the Users page: it opens a page where organization owners and tenant admins can copy the email addresses of everyone in an organization who has not been deactivated, separated by commas or, for Outlook, by semicolons.

**2026.09.16.1**

* Fixed members not being reactivated after they are re-enabled in your identity provider.
* Changed SCIM provisioning to reject requests to deactivate an organization's Primary Owner or a tenant's last admin until ownership is transferred or another admin is added.
* Changed SCIM provisioning to return an error that says what to do first when an identity provider deactivates or changes the email address of a member who is not yet linked to their directory entry.
* Changed sign-in for accounts that belong to no organization and are not tenant admins but still held a Primary Owner role: they now sign in like any other member.
* Changed sign-in: a network that starts sign-ins unusually fast is briefly told to try again.
* Added a check of the Issuer against what your identity provider publishes when you save OIDC single sign-on.
* Added a Test sign-in button to the Single sign-on settings on the tenant portal's Identity and access page, so a tenant admin can check their own sign-in through their identity provider.
* Added **Sign out everywhere** to each member's row menu on the Users page, which ends all of that member's sessions; the Compliance API records it as `user.sessions_revoked`.
* Added the option to enforce settings whose values are hidden after saving, such as Telemetry headers, from the Admin Console.
* Added the **Claude Desktop home** setting on the Config page, which sets Chat, Advanced file analysis, and Cowork in Claude Desktop together. It needs Claude Desktop 1.52386.0 or later.

**2026.09.15.1**

* Fixed directory provisioning (SCIM) rejecting some of the user updates that Microsoft Entra ID sends by default.
* Changed what removing a tenant admin does for someone who is not yet in an organization: they can no longer request an emailed sign-in link and are placed by the sign-in routing rules at their next single sign-on, like any other member.
* Changed where Claude Desktop looks for Anthropic's published model catalog (model names, descriptions, and effort options): starting with the first Claude Desktop release that supports the setting, the app requests it from your Claude for Government host instead of `downloads.claude.ai`, and keeps using the catalog it already has when the host has no copy.
* Improved how service updates are applied so that answers still being generated when an update begins have longer to finish.
* Added more checks of your identity provider's signing certificate when you save SAML single sign-on.
* Added the **Let members create skills** setting under Config > Integrations, on by default: turning it off stops members from creating or uploading skills of their own in Claude Desktop.

**2026.09.11.1**

* (breaking) Changed the **Telemetry endpoint** setting on the Config page to check its host name more strictly when you save; an address that is already saved stays until the setting is next changed.
* Changed plugin uploads to ask for the Runs code confirmation when a plugin's `settings.json` sets anything other than its default agent or a `$schema` reference, such as a status line.
* Added tenant-level Compliance API keys: tenant administrators can create, list, and revoke them on the tenant portal's **Compliance API keys** page under Settings, and a tenant-level key returns the events of every organization in the tenant together with tenant-level activity.
* Improved accessibility in the Admin Console for people who use the operating system's reduce motion setting or a screen reader.
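
Plugin authors can estimate whether `settings.json` will trigger the Runs code confirmation before uploading. A minimal sketch: the function name is hypothetical, treating `agent` as the key for the default agent is an assumption, and other parts of a plugin that might trigger the confirmation are not covered.

```python
import json

# Assumption: the default agent is stored under a top-level "agent" key.
EXEMPT_KEYS = {"agent", "$schema"}


def settings_need_confirmation(settings_json: str) -> bool:
    """Hypothetical check: True if any top-level key is not exempt."""
    settings = json.loads(settings_json)
    return bool(set(settings) - EXEMPT_KEYS)
```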

**2026.09.10.1**

* Fixed imports of Claude for Government Web chats into Claude Desktop failing with "This account doesn't match your organization" for members of tenants that now use directory provisioning (SCIM) but did not use it on Claude for Government Web.
* Added the **Let members add plugin marketplaces** and **Let members add their own plugins** settings under Config > Integrations at the tenant, organization, and group levels, both off by default. Members on Claude Desktop 1.37937.0 or later can no longer add plugin marketplaces or their own plugins unless an admin turns these on; marketplaces and plugins they already added keep working.
* Changed the **Claude Code** and **Claude for Microsoft 365** switches under Config > Product availability so that turning a product off takes effect at once for members already signed in to it, instead of waiting for the product to re-read its settings; a member who signs in to Claude for Microsoft 365 while it is off is now told so on the sign-in page.
* Added the **IPv6 in the sandbox** setting under Config > Access and models at the tenant, organization, and group levels, off by default: when it is on, Claude Desktop on macOS and Windows lets tools in its sandbox reach IPv6-only hosts during Cowork tasks. The setting takes effect once a Claude Desktop release that supports it is available.

**2026.09.09.1**

* Changed how the **Telemetry headers** setting and your connectors are delivered to Claude Desktop, ahead of Claude Desktop retiring the older formats: nothing changes in your settings or for members, and the notice about deprecated configuration fields that Claude Desktop 1.40609.0 or later can show no longer lists them.

**2026.09.08.1**

* Fixed web fetch failing in Claude Desktop's Code sessions on networks that block `api.anthropic.com`: sessions no longer contact that host before fetching a page, which takes effect on Claude Desktop 1.37937.0 or later after a restart.
* Fixed the sign-in page that Claude Desktop opens in the browser: when opened without a code or with an expired one, it showed an error instead of a field to enter the code.

**2026.09.04.1**

* Changed the limit on a member's active app sign-ins from 3 shared across the Claude apps to 6 in each app: a new sign-in over the limit now signs out the one closest to expiring instead of the oldest.
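
The new limit and sign-out order can be modeled as follows. A sketch under stated assumptions: `SignIn`, its fields, and `add_sign_in` are hypothetical, and times are plain numbers for brevity.

```python
from dataclasses import dataclass

MAX_PER_APP = 6


@dataclass(frozen=True)
class SignIn:
    """Hypothetical record of one active app sign-in."""
    id: str
    app: str
    expires_at: int


def add_sign_in(active, new):
    """Return the member's sign-ins after adding `new`."""
    kept = list(active)
    same_app = [s for s in kept if s.app == new.app]  # the limit is per app
    if len(same_app) >= MAX_PER_APP:
        # Sign out the one closest to expiring, whatever its age.
        kept.remove(min(same_app, key=lambda s: s.expires_at))
    return kept + [new]
```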

**2026.09.03.1**

* Fixed Admin Console pages sometimes loading part light and part dark when your computer is set to dark mode, which made some text hard to read.
* Improved the Admin Console for tenant admins who manage several organizations: every page shows which organization or tenant your changes apply to.

**2026.09.02.1**

* Fixed the Sessions page under Account showing every app sign-in as "Desktop app": each sign-in now names its app, or reads "Claude app" when the app is not known.
* (breaking) Changed the **Telemetry endpoint** setting under Config > Compliance and telemetry to refuse an address products can't use, such as one with a password or a `?` query; an address you already saved is checked only when you next change the setting.
* (breaking) Changed the **Telemetry resource attributes** setting under Config > Compliance and telemetry to refuse a value longer than 255 bytes, where a space or an accented letter counts as three or more bytes; values you already saved are checked only when you next change the setting.
* (breaking) Changed the **Advanced file analysis in Chat** setting under Config > Product availability to apply only on Claude Desktop 1.14271.0 or later; on 1.13576.0, the only earlier version with this feature, it is off until the app is updated.
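
A saved telemetry endpoint can be tested against the new rule before you next change it. A minimal sketch with a hypothetical helper: the endpoint check covers only the two cases named above.

```python
from urllib.parse import urlsplit


def endpoint_looks_usable(url: str) -> bool:
    """Hypothetical check: no password and no '?' query."""
    return urlsplit(url).password is None and "?" not in url
```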

**2026.08.28.1**

* Improved screen reader and keyboard support in the Admin Console: actions such as revoking a key or saving seats now announce their result, and keyboard focus returns to the control you used instead of being lost.
* Changed the main button on the sign-in pages to a dark button with a white label so it is easier to read; the page an emailed sign-in link opens now announces its result to screen readers.
* Added the **Restart deadline for configuration changes** setting under Config > Compliance and telemetry: it sets how long members can keep working after a settings change before Claude Desktop requires the restart that applies it, and takes effect on Claude Desktop 1.40609.0 or later.
* Added a search box to the Config page that finds a setting by its name or description and takes you to it.

**2026.08.26.1**

* Fixed members on the default 24-hour **Session idle timeout** being signed out a day after signing in even when they had kept using Claude; the timeout now counts from a member's last activity.
* Improved screen reader support in the Admin Console: dialog options, repeated buttons, and usage meters are announced with distinct names, every page has its own browser title, and the setup wizards move keyboard focus to the new step's heading when you change steps.
* Changed the **Session idle timeout** setting so a tenant admin can set it as high as 96 hours (5,760 minutes); the default is still 24 hours. A previously saved tenant value above 24 hours, which was ignored until this release, now applies, up to 96 hours.
* Added connector management to the Group configuration pages: tenant admins and organization owners can add connectors for one directory group or override inherited ones, and these changes appear as new activity types in the Compliance API feed.
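
The two idle timeout changes in this release combine into one calculation. A minimal sketch with a hypothetical helper, assuming the value is stored in minutes and that `None` means the default applies.

```python
from datetime import datetime, timedelta

DEFAULT_MINUTES = 24 * 60  # 1,440
MAX_MINUTES = 96 * 60      # 5,760


def session_expiry(last_activity: datetime, saved_minutes=None) -> datetime:
    """Hypothetical model: when an idle member is signed out."""
    # Assumption: None means the tenant has not set a value.
    minutes = DEFAULT_MINUTES if saved_minutes is None else saved_minutes
    # The clock starts at the last activity, not at sign-in.
    return last_activity + timedelta(minutes=min(minutes, MAX_MINUTES))
```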

**2026.08.25.2**

* Fixed adding a plugin or marketplace under Config > Integrations > Plugins failing with "Something went wrong" for all but the smallest zip files.
* Added text alternatives to the charts on the Admin Console's Analytics page: screen readers announce each chart by name and can read its plotted values as a table.

**2026.08.25.1**

* Fixed the **By product** table on the Analytics page counting Claude for Microsoft 365 activity as "Unknown".

**2026.08.24.1**

* Fixed Admin Console pages cutting off setting names, values, and buttons at high browser zoom or in narrow windows; content now wraps instead of scrolling sideways.
* Added two settings under Config > Compliance and telemetry: **Application event level (Claude Desktop)** chooses how much of Claude Desktop's application event log goes to your telemetry collector, and **Telemetry resource attributes (Claude Desktop)** adds your own labels to every record.