# Moving from Claude for Government Web
Source: https://claude.com/docs/government/moving-from-web

Find answers to the questions agencies ask most often when moving from Claude for Government Web to Claude Desktop.

> **Who this is for:** Administrators and IT staff at an agency that used Claude for Government Web (the web app) and is moving its users to Claude Desktop connected to Claude for Government. If you use Claude but don't administer it, see [Import your data from Claude for Government Web](/docs/government/desktop/import) instead.

This page answers the questions that come up only during the move and links each one to the page with the details. For anything specific to your agency's agreement, contact your Anthropic representative.

## What the move involves

* **Can users still open the web app?** No, Claude for Government Web is retired. Users can still [run the import](/docs/government/desktop/import).
* **Do users need the Claude Desktop app?** Yes. After the move, people use Claude in the Claude Desktop app (Chat, Cowork, and Code), which your IT team deploys. They use the browser only to sign in, view [their account](/docs/government/account/overview), and do administrative tasks. See [Connect Claude Desktop to Claude for Government](/docs/government/deploy-desktop/configure).
* **What changes for users?** They work in the Claude Desktop app instead of a browser, and conversations, projects, and files are stored on each user's device, so projects aren't shared between people. Administrators can still give everyone in the tenant or in one organization the same skills by adding them as a plugin in the admin portal. See [Data storage and retention](/docs/government/security/security-and-data-handling#data-storage-and-retention), [Chat and Cowork differences](/docs/government/security/security-and-data-handling#chat-and-cowork-differences), and [Skills for administrators](/docs/government/desktop/skills#skills-for-administrators). For a team that used a shared project, see [Replace shared projects from Claude for Government Web](/docs/government/replace-shared-projects).
* **Does anything carry over from the web app?** Each user can copy their own conversations and projects with the [Claude for Government Web import](/docs/government/desktop/import). Roles and administrative settings aren't copied from the web app, so your administrators set up the admin portal themselves, starting with the [setup wizard](/docs/government/tenant-admin/setup-wizard).
* **Do Compliance API keys carry over from the web app?** No. Create a new key in the admin portal and point your SIEM or log tool at the new address. A tool left on the old address misses new events and may show no error. Event types and request parameters also differ from the web app's. See [Compliance API](/docs/government/org-admin/compliance-api).
* **Can the web app's application be deleted from your identity provider?** Check the **Single sign-on** card on [Identity and access](/docs/government/tenant-admin/identity-and-access#single-sign-on) first. If the card's **Redirect URI / ACS URL** appears in that application, Claude for Government signs people in through it. In that case, deleting the application stops single sign-on for everyone, and removing users from it can stop single sign-on for those users.
* **What does each user do?** Install or receive Claude Desktop, choose **Sign in with your organization**, and optionally [run the import](/docs/government/desktop/import).
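
Two of the answers above describe mistakes that are easy to miss: a log tool left on the old address may show no error, and the web app's identity provider application may still handle sign-in. The following is a minimal sketch of both checks, assuming you can read the newest event timestamp from your SIEM and copy the URLs configured in the identity provider application. The function names, the 24-hour threshold, and the example URLs are hypothetical, and the sketch doesn't call the Compliance API.

```python
from datetime import datetime, timedelta, timezone


def feed_is_stale(newest_event, now, max_gap=timedelta(hours=24)):
    """Return True if no event has arrived within max_gap (hypothetical helper)."""
    # Assumption: 24 hours without events is unusual for your agency; tune it.
    return newest_event is None or now - newest_event > max_gap


def app_handles_sign_in(acs_url, app_urls):
    """Return True if the card's Redirect URI / ACS URL is in the application."""
    def normalize(url):
        # Ignore surrounding whitespace and a trailing slash from copy and paste.
        return url.strip().rstrip("/")

    return normalize(acs_url) in {normalize(url) for url in app_urls}


now = datetime(2025, 1, 10, tzinfo=timezone.utc)
print(feed_is_stale(datetime(2025, 1, 8, tzinfo=timezone.utc), now))  # True

# Hypothetical placeholder URLs; copy the real values from each console.
card_url = "https://sso.example.gov/acs"
print(app_handles_sign_in(card_url, ["https://sso.example.gov/acs/"]))  # True
```

Checking the age of the newest event catches a feed that has gone quiet even when the tool reports no error. A `False` result from the second check means only that the URL wasn't in the list you supplied.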

## First sign-ins and the admin portal

* **Where is the admin portal?** In the browser, at your Claude for Government address followed by `/gateway`, not in the Claude Desktop app. See [The three views](/docs/government/overview#the-three-views) for which view each role opens.
* **How does the first administrator sign in before single sign-on is connected?** They use the sign-in page at your Claude for Government address followed by `/gateway`, which can email them a single-use sign-in link. See [Tenant setup wizard](/docs/government/tenant-admin/setup-wizard).
* **How are user accounts created?** At each person's first sign-in through a routing rule, or ahead of time through SCIM. See [Routing rules](/docs/government/tenant-admin/identity-and-access#routing-rules) and [How seats are assigned automatically](/docs/government/org-admin/seats#how-seats-are-assigned-automatically).
* **Single sign-on works, but users are told they haven't been added to an organization.** A routing rule must cover them. See [Routing rules](/docs/government/tenant-admin/identity-and-access#routing-rules) and the [Readiness](/docs/government/tenant-admin/readiness) page.
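
As a rough planning aid, the sketch below builds the admin portal address and lists people that no routing rule would cover. It assumes you can export a roster from your identity provider, and it models each rule as a provisioning rule, which matches on synced directory groups. The helper names, field names, groups, and addresses are hypothetical.

```python
def gateway_url(base_address):
    """Append /gateway to the Claude for Government address (hypothetical helper)."""
    return base_address.rstrip("/") + "/gateway"


def uncovered_users(users, rules):
    """Return the emails of users for whom no rule returns True."""
    return [u["email"] for u in users if not any(rule(u) for rule in rules)]


# Hypothetical roster and address.
roster = [
    {"email": "ana@example.gov", "groups": {"policy"}},
    {"email": "ben@example.gov", "groups": {"contractors"}},
]
# A provisioning rule matches on a synced directory group.
rules = [lambda user: "policy" in user["groups"]]

print(gateway_url("https://claude.example.gov/"))  # https://claude.example.gov/gateway
print(uncovered_users(roster, rules))  # ['ben@example.gov']
```

Each rule is a plain function, so you can swap in whatever condition your real routing rules use.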

## Deployment and network

* **Is this a separate government app?** No, it's the same Claude Desktop app used everywhere. Managed settings that your IT team deploys connect it to Claude for Government, and until a device has them, the app shows the regular claude.ai sign-in. See [Deploy to your fleet](/docs/government/deploy-desktop/configure#deploy-to-your-fleet) and [Order of deployment](/docs/government/deploy-desktop/configure#order-of-deployment).
* **Which hosts must the firewall allow, and what if claude.ai is blocked?** See [Network egress, required domains, and proxies](/docs/government/security/security-and-data-handling#network-egress-required-domains-and-proxies) and [Network access](/docs/government/deploy-desktop/configure#network-access).
* **Can Chat be rolled out first and Cowork enabled later?** Yes. See [If some devices are not ready for Cowork](/docs/government/deploy-desktop/windows-checklist#if-some-devices-are-not-ready-for-cowork).
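
To spot-check firewall rules from a test device, you could try a TCP connection to each required host. This is a minimal sketch, assuming the hosts are reached directly on port 443; take the host list from the network pages linked above. The function name is hypothetical.

```python
import socket
import sys


def unreachable_hosts(hosts, port=443, timeout=5.0):
    """Return the hosts that don't accept a TCP connection (hypothetical helper)."""
    failed = []
    for host in hosts:
        try:
            # Assumption: direct access on port 443, with no proxy in between.
            with socket.create_connection((host, port), timeout=timeout):
                pass
        except OSError:  # Covers DNS failures, refusals, and timeouts.
            failed.append(host)
    return failed


if __name__ == "__main__":
    # Pass the required hostnames as command-line arguments.
    for host in unreachable_hosts(sys.argv[1:]):
        print(f"cannot reach {host}")
```

A successful connection shows only that the port is open. The check doesn't go through a proxy or test TLS, so a device that relies on a proxy can fail it even when the network is configured correctly.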

## The Claude for Government Web import

* **How do users bring over their conversations and projects?** Each user runs the import themselves, once their Claude Desktop is [up to date](/docs/government/desktop/import#before-you-begin). See [Import your data from Claude for Government Web](/docs/government/desktop/import).
* **Can administrators remind users to run the import?** Yes. Turn on the [**Show the Claude for Government Web import banner**](/docs/government/config/settings#show-the-claude-for-government-web-import-banner) switch on the **Config** page.
* **Is the import enabled in an organization that you add?** Not always. Move one person into the [new organization](/docs/government/tenant-admin/organizations#after-you-add-an-organization) first, and have them [start an import](/docs/government/desktop/import#run-the-import). If Claude Desktop doesn't offer it, ask your Anthropic representative to enable the import before you move everyone else in. When Anthropic enables it, Claude Desktop asks anyone already in that organization to restart within your [restart deadline](/docs/government/config/settings#restart-deadline-for-configuration-changes).
* **The Import & export page in Claude Desktop says import isn't enabled.** See [Troubleshooting](/docs/government/desktop/import#troubleshooting) on the import page.
* **What comes across, and how does a user redo an import?** See [Things to know](/docs/government/desktop/import#things-to-know) and [Remove an import](/docs/government/desktop/import#remove-an-import).

## Records from the web app

For a legal hold or records request that covers the web app, or to ask how long your agency's data is kept, contact your Anthropic representative.

* **Does Anthropic still have conversations from the web app?** Yes. Anthropic keeps conversations, projects, and files from the web app so that users can [import them](/docs/government/desktop/import).
* **Can administrators export users' conversations from the web app?** No. Each user imports their own conversations after signing in with their work account, so have people run the import before they leave your agency.
* **Is an import a complete record?** No. It leaves out some data, such as files that a user added to a colleague's project. See [what the import copies](/docs/government/desktop/import) and [Things to know](/docs/government/desktop/import#things-to-know).
* **Can administrators download the web app's audit events or usage figures?** No. The [Compliance API](/docs/government/org-admin/compliance-api) and the [Analytics](/docs/government/org-admin/analytics) page don't include activity in the web app.
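
Because only the user can run their import, it may help to track who is leaving soon and hasn't imported yet. The sketch below assumes you keep your own list of last working days and self-reported import status; neither comes from Claude for Government here. The function name, field names, 30-day window, and sample people are hypothetical.

```python
from datetime import date, timedelta


def needs_import_reminder(people, today, window=timedelta(days=30)):
    """Return emails of people leaving within the window who haven't imported."""
    # Assumption: "imported" is self-reported; "last_day" is None if not leaving.
    pending = [
        p for p in people
        if not p["imported"]
        and p["last_day"] is not None
        and today <= p["last_day"] <= today + window
    ]
    # Soonest departure first.
    return [p["email"] for p in sorted(pending, key=lambda p: p["last_day"])]


# Hypothetical sample data.
people = [
    {"email": "ana@example.gov", "imported": False, "last_day": date(2025, 3, 20)},
    {"email": "ben@example.gov", "imported": True, "last_day": date(2025, 3, 5)},
    {"email": "cy@example.gov", "imported": False, "last_day": date(2025, 3, 7)},
    {"email": "di@example.gov", "imported": False, "last_day": None},
]
print(needs_import_reminder(people, date(2025, 3, 1)))  # ['cy@example.gov', 'ana@example.gov']
```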

## Other questions

Everything that isn't specific to the move, such as single sign-on, SCIM, seats, usage limits, settings, and connectors, is in the [Claude for Government administrator guide](/docs/government/overview) and the pages listed beside it. Security and compliance reviewers should start at [Security and data handling](/docs/government/security/security-and-data-handling). To report a problem, administrators contact their Anthropic representative or use the **Support** link in the admin portal footer. Service status is on [status.claude.com](https://status.claude.com) under Claude for Government.