# Video walkthroughs for administrators
Source: https://claude.com/docs/government/video-walkthroughs

Watch short narrated walkthroughs of setting up and running Claude for Government for your agency.

> **Who this is for:** Tenant administrators, organization owners, and IT administrators who set up and run Claude for Government. If you use Claude Desktop but don't administer it, see [Video walkthroughs for Claude Desktop](/docs/government/desktop/video-walkthroughs) instead.

Each video is one to three minutes long and narrated, with on-screen captions.

## Admin series

The videos follow the order of a first setup.

### Finding your way around

How a tenant, its organizations, and their users fit together, how administrators sign in to the web portal, and how to move between the admin, tenant, and account views. The portal's links refer to the account view as the user view. Read more: [The three views](/docs/government/overview#the-three-views).

Video: Finding your way around (1 min 39 s). Narrated with an AI-generated voice, with on-screen captions.

> **Transcript**
>
> Your tenant is your agency's deployment. It holds your organizations, and each organization holds users. Tenant administrators manage the tenant, and owners manage their organization.
>
> This video shows the web portal, which you open in a browser. It is separate from Claude Desktop and the other Claude apps, where members use Claude.
>
> In a browser, open your agency's Claude for Government address followed by /gateway, and enter your work email.
>
> Select Continue, and your agency's usual sign-in page opens.
>
> After you sign in, acknowledge the system-use notification.
>
> This is the admin view, where owners manage their organization.
>
> Under People, Users lists each member's role and seat tier.
>
> Under Settings, Readiness shows what is blocking members from using Claude.
>
> The links in the footer switch between views. Select Switch to user view.
>
> The user view shows your own account, usage, and sessions.
>
> Switch to admin view takes you back.
>
> Tenant administrators also get Switch to tenant view.
>
> The tenant view covers every organization. Select an organization's name to open its admin view.
>
> In the tenant view, Readiness shows what is blocking each organization, and where to fix it.
>
> Admins, under Settings, lists the tenant administrators. Keep at least two.
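
The hierarchy and the views each person can open can be modeled in a few lines. This is a minimal sketch, not the portal's data model: the class names, view labels, and email addresses are hypothetical. Everyone can open the user view.

```python
from dataclasses import dataclass, field


# Hypothetical model: a tenant holds organizations, and each one has owners.
@dataclass
class Organization:
    name: str
    owners: set[str] = field(default_factory=set)


@dataclass
class Tenant:
    admins: set[str]
    organizations: list[Organization]


def views_for(email: str, tenant: Tenant) -> set[str]:
    """Return the views this person can open."""
    views = {"user"}  # Everyone can see their own account.
    is_tenant_admin = email in tenant.admins
    if is_tenant_admin:
        views.add("tenant")
    for org in tenant.organizations:
        # Owners get their own organization's admin view; tenant admins get all of them.
        if is_tenant_admin or email in org.owners:
            views.add(f"admin:{org.name}")
    return views


tenant = Tenant(
    admins={"marcus@agency.example"},
    organizations=[
        Organization("Operations Bureau", owners={"priya@agency.example"}),
        Organization("Research Office"),
    ],
)
print(sorted(views_for("priya@agency.example", tenant)))
# ['admin:Operations Bureau', 'user']
```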

### Verify your domain and connect single sign-on

Claiming and verifying your agency's email domain, then connecting your identity provider with OIDC or SAML in the setup wizard. Read more: [Step 2: Domains](/docs/government/tenant-admin/setup-wizard#step-2-domains) and [Single sign-on](/docs/government/tenant-admin/identity-and-access#single-sign-on).

Video: Verify your domain and connect single sign-on (1 min 44 s). Narrated with an AI-generated voice, with on-screen captions.

> **Transcript**
>
> Before your members can sign in, your tenant needs a verified email domain and a connection to your identity provider.
>
> Until single sign-on is connected, tenant administrators sign in with a link sent by email.
>
> Enter your email, select Email me a sign-in link, and open the link from your inbox.
>
> In the tenant view, select Resume setup to open the setup wizard.
>
> On the Domains step, start with the agency domain in your own email address. If it isn't verified yet, enter it and select Claim. The page shows a DNS record to publish.
>
> Your DNS administrator publishes the record. Once it is live, select Verify now.
>
> Next is the Single sign-on step. It shows values for your identity provider. Create an application in your provider, and paste in the ones that apply.
>
> For OIDC, enter your provider's details and select Connect. The connection applies to everyone right away, including you, so select Test sign-in before you sign out.
>
> Administrators keep the emailed link as a fallback. It works for addresses at a verified domain.
>
> If your provider uses SAML instead, paste its metadata XML on the SAML tab.
>
> Sign-in has to start from a Claude app or the web portal, which then sends people to your provider.
>
> New people cannot sign in until a routing rule places them in an organization. That is the wizard's Routing step.
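
The sign-in rules in this transcript depend on a few conditions that are easier to compare side by side. The sketch below is an illustration, not the service's logic: the function and parameter names are hypothetical.

```python
# Hypothetical helper that summarizes the sign-in rules described above.
def sign_in_options(
    email: str,
    *,
    is_tenant_admin: bool,
    is_primary_owner: bool,
    is_new: bool,
    matches_routing_rule: bool,
    sso_connected: bool,
    verified_domains: set[str],
) -> set[str]:
    domain = email.rsplit("@", 1)[-1].lower()
    options = set()

    # Tenant administrators use the emailed link before SSO is connected.
    # Afterward it is a fallback for Primary Owners and tenant administrators
    # whose addresses are at a verified domain.
    if is_tenant_admin and not sso_connected:
        options.add("email link")
    if sso_connected and (is_tenant_admin or is_primary_owner) and domain in verified_domains:
        options.add("email link")

    # SSO applies once connected, but new people need a routing rule first.
    if sso_connected and (not is_new or matches_routing_rule):
        options.add("sso")

    return options


new_person = sign_in_options(
    "rosa@agency.example",
    is_tenant_admin=False,
    is_primary_owner=False,
    is_new=True,
    matches_routing_rule=False,
    sso_connected=True,
    verified_domains={"agency.example"},
)
print(new_person)  # set()
```

The empty result for a new person is the gap that the Routing step closes.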

### Organizations, seats, and routing rules

Adding a sign-in routing rule that places new people in the right organization, adding an organization, and giving it seats. Read more: [Routing rules](/docs/government/tenant-admin/identity-and-access#routing-rules).

Video: Organizations, seats, and routing rules (1 min 37 s). Narrated with an AI-generated voice, with on-screen captions.

> **Transcript**
>
> Routing rules decide which organization people land in. Organizations hold users, seats, and settings.
>
> Marcus, a tenant administrator, signs in and opens the tenant view from the footer.
>
> A new colleague, Rosa, tries to sign in. No routing rule covers Rosa yet, so the page says Almost there.
>
> On Identity and access, the attempt is listed under Rejected sign-ins. Select Test in preview. The preview shows that no rule matches Rosa yet.
>
> Under Sign-in routing, add the first rule. Choose who it covers and which organization they go to, then select Add rule. Rules run top to bottom, and the first match wins.
>
> Run the preview again. The new rule for Operations Bureau now matches.
>
> Rosa signs in again and lands in Operations Bureau.
>
> On Organizations, expand Add organization. Fill in the form, here for Research Office, and choose its billing account. Then select Add.
>
> On Seats, Marcus gives Research Office seats from the billing account's pool, then selects Save.
>
> Research Office also needs a routing rule. To route people by group, use directory sync, which has its own video.
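
Top-to-bottom, first-match evaluation can be sketched as follows. This is a minimal illustration of email domain rules, which match the domain of the email address exactly; the `Rule` and `route` names and the `agency.example` domain are hypothetical.

```python
from dataclasses import dataclass
from typing import Optional


@dataclass(frozen=True)
class Rule:
    domain: str        # An email domain rule matches one verified domain exactly.
    organization: str


def route(email: str, rules: list[Rule]) -> Optional[str]:
    """Return the organization of the first matching rule, or None."""
    domain = email.rsplit("@", 1)[-1].lower()
    for rule in rules:  # Top to bottom.
        if rule.domain == domain:
            return rule.organization  # First match wins; later rules are skipped.
    return None  # No match: the sign-in is rejected ("Almost there").


rules: list[Rule] = []
print(route("rosa@agency.example", rules))  # None

rules.append(Rule("agency.example", "Operations Bureau"))
print(route("rosa@agency.example", rules))  # Operations Bureau
```

Only one rule can exist for any given condition, so a second organization cannot get its own rule for the same domain. To place people by group, use a provisioning rule.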

### Directory sync (SCIM) and group mappings

Connecting SCIM provisioning, routing directory groups to organizations, and mapping groups to seat tiers and roles. Read more: [SCIM provisioning](/docs/government/tenant-admin/identity-and-access#scim-provisioning) and [Group mappings](/docs/government/org-admin/provisioning).

Video: Directory sync (SCIM) and group mappings (1 min 36 s). Narrated with an AI-generated voice, with on-screen captions.

> **Transcript**
>
> Directory sync, also called SCIM provisioning, is optional. It brings in users and groups from your identity provider. You route the groups to organizations, then map them to seat tiers and roles.
>
> In the tenant view, on Identity and access, open SCIM provisioning. Copy the SCIM base URL, then select Generate token.
>
> The token is shown only once. Copy it before you select Done.
>
> In your provider's provisioning settings, paste both values, choose the users and groups to sync, and turn provisioning on.
>
> After the first sync, your groups appear under Directory groups. Synced people not yet linked to an account wait in a list on the same page.
>
> Under Provisioning rules, route groups to organizations. The first match wins, so add the narrower group first.
>
> In an organization's admin view, People now includes Group mappings. Map groups to seat tiers and roles there. For roles, start with a group that holds all your Owners and no one else, and map it to Owner.
>
> On Users, the provisioned members now hold their mapped seat tier and role.
>
> While sync is connected, your directory is the source of truth. A role or seat tier that you set by hand can be overwritten, so make lasting changes in your directory or your group mappings.
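
Two behaviors here are easy to miss: rule order decides the organization, and a sync can replace values set by hand. The sketch below illustrates both. The group names, tier names, and functions are hypothetical. For seat tiers, the mapped group highest in your tenant's group priority decides. Roles are left out, because an order you can't see or change decides them.

```python
from typing import Optional

Mapping = list[tuple[str, str]]  # Ordered (directory group, value) pairs.


def first_match(groups: set[str], mapping: Mapping) -> Optional[str]:
    """Return the value for the first listed group the person belongs to."""
    return next((value for group, value in mapping if group in groups), None)


def apply_sync(member: dict, groups: set[str], tiers: Mapping) -> dict:
    """Return a copy of the member with the mapped seat tier replacing a hand-set one.

    Covers only a member in a mapped group whose tier has a free seat.
    """
    updated = dict(member)
    updated["tier"] = first_match(groups, tiers)  # Tiers listed in group priority order.
    return updated


groups = {"all-staff", "research-staff"}  # Hypothetical group names.
narrow_first = [("research-staff", "Research Office"), ("all-staff", "Operations Bureau")]
print(first_match(groups, narrow_first))        # Research Office
print(first_match(groups, narrow_first[::-1]))  # Operations Bureau

hand_set = {"tier": "Tier B"}  # Hypothetical tier names.
synced = apply_sync(hand_set, groups, [("all-staff", "Tier A")])
print(synced)  # {'tier': 'Tier A'}
```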

### Users, seat tiers, and Readiness for organization owners

Checking the **Readiness** page, assigning seat tiers and roles on the **Users** page, and reviewing the **Tiers** page. Read more: [Organization administration](/docs/government/org-admin/overview).

Video: Organization owners: users, seat tiers, and Readiness (1 min 48 s). Narrated with an AI-generated voice, with on-screen captions.

> **Transcript**
>
> In an organization, a member's role decides what they can manage, and their seat tier decides which models they can use and how much. Readiness shows what still blocks your members.
>
> Marcus, a Primary Owner, signs in and lands on the organization admin view.
>
> Under Settings, Readiness lists what blocks members. Every required step is done, but one optional item remains: Assign seat tiers to members. Select Open Users.
>
> Users lists every member with their role, seat tier, usage against the five-hour and seven-day limits, and last login.
>
> Wen is Unassigned. Wen can sign in, but Claude Desktop offers no models. Choose a tier from the Seat tier dropdown. The change applies at once, and the models appear the next time Wen starts Claude Desktop.
>
> Roles are User, Owner, and Primary Owner. Keep at least two Primary Owners, so one can always promote a replacement. From Priya's Role dropdown, Marcus chooses Primary Owner.
>
> Tiers lists the seat tiers available to your organization, and your tenant can let you create your own.
>
> Model access comes from the seat tier, never from the role. Tenant administrator is separate from these roles. If directory groups set roles or tiers, change the group in your provider.
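
Role and seat tier are independent, which a short review script can make concrete. This is a sketch over hypothetical data: the tier name, model names, and functions are placeholders, not product values or an API.

```python
from dataclasses import dataclass
from typing import Optional

TIER_MODELS = {"Tier A": ["model-1", "model-2"]}  # Hypothetical tier and models.


@dataclass
class Member:
    name: str
    role: str            # "User", "Owner", or "Primary Owner".
    tier: Optional[str]  # None means Unassigned.


def models_for(member: Member) -> list[str]:
    """Look up models by seat tier only; the role is never consulted."""
    return TIER_MODELS.get(member.tier, [])


def review(members: list[Member]) -> list[str]:
    """List unassigned members and flag fewer than two Primary Owners."""
    findings = [f"{m.name}: assign a seat tier" for m in members if m.tier is None]
    if sum(m.role == "Primary Owner" for m in members) < 2:
        findings.append("promote a second Primary Owner")
    return findings


members = [
    Member("Marcus", "Primary Owner", "Tier A"),
    Member("Priya", "Owner", "Tier A"),
    Member("Wen", "User", None),
]
print(review(members))
# ['Wen: assign a seat tier', 'promote a second Primary Owner']
```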

### Config essentials

Editing settings on the **Config** page for an organization or for one directory group, turning on web search, reviewing the session idle timeout, and locking a value for every organization from the tenant. Read more: [How Config works](/docs/government/config/overview).

Video: Config essentials (1 min 44 s). Narrated with an AI-generated voice, with on-screen captions.

> **Transcript**
>
> Config sets product behavior for the people you manage. The tenant and each organization have the same page, and each level starts from the one above it.
>
> In the admin view, open Config under Settings. The scope bar at the top shows which level you are editing.
>
> Product availability decides which products and features members get. Here the organization turns Code in Claude Desktop off and saves.
>
> To treat one directory group differently, choose it in the scope bar. Here the organization turns Code in Claude Desktop back on for that group and saves. Then choose the organization again in the scope bar.
>
> Under Integrations, Web search is off by default. Turn it on and save, then acknowledge how search works. Require approval for each search stays on, so members approve every search.
>
> Under Sessions and access, Session idle timeout signs out inactive members. Lower levels can only shorten it.
>
> A tenant administrator can lock a value for everyone. In the tenant view, open Config. Under Appearance, turn on the Claude Desktop banner and enter its text. Choose Must use this value, then save.
>
> Back in the organization's Config, the banner is locked and cannot be changed there.
>
> You do not need to push anything. Claude Desktop checks for changes at launch and while it runs, and asks members to restart when a change needs it.
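
Inheritance, locks, and the shorten-only timeout can be sketched as one lookup that walks from the tenant down. This is an illustration, not the product's resolver: the setting keys and values are hypothetical.

```python
from dataclasses import dataclass, field
from typing import Any

SHORTEN_ONLY = {"idle_timeout_minutes"}  # Hypothetical key name.


@dataclass
class Level:
    values: dict[str, Any] = field(default_factory=dict)
    locked: set[str] = field(default_factory=set)  # "Must use this value".


def resolve(key: str, levels: list[Level]) -> Any:
    """Resolve a setting, with levels ordered tenant, organization, group."""
    value = None
    for level in levels:
        if key in level.values:
            candidate = level.values[key]
            if key in SHORTEN_ONLY and value is not None:
                # Lower levels can only shorten this setting.
                candidate = min(value, candidate)
            value = candidate
        if key in level.locked:
            break  # Lower levels cannot change a locked value.
    return value


tenant = Level({"code": True, "banner": "Agency notice", "idle_timeout_minutes": 60}, {"banner"})
org = Level({"code": False, "banner": "Org notice", "idle_timeout_minutes": 30})
group = Level({"code": True})

print(resolve("code", [tenant, org]))                         # False
print(resolve("code", [tenant, org, group]))                  # True
print(resolve("banner", [tenant, org, group]))                # Agency notice
print(resolve("idle_timeout_minutes", [tenant, org, group]))  # 30
```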

### Connectors and plugins

Setting up the Microsoft 365 connector, adding a connector of your own with a tool policy, and adding a plugin. Read more: [Connectors](/docs/government/connectors/overview) and [Manage plugins and connectors](/docs/government/config/plugins-and-connectors).

Video: Connectors and plugins (1 min 45 s). Narrated with an AI-generated voice, with on-screen captions.

> **Transcript**
>
> A connector lets Claude reach another service, such as Microsoft 365 or a system of your own. A plugin packages skills and commands for Claude Desktop.
>
> Microsoft 365 setup starts in Microsoft Entra. An Entra administrator registers an application, approves its permissions, and sends you the tenant ID and the client ID.
>
> On Config, under Integrations, expand Microsoft 365 and paste the two IDs. Keep Azure cloud on Commercial unless your Microsoft tenant is in GCC High or DoD. Check that Access matches what Entra approved, and save.
>
> Members then connect Microsoft 365 in Claude Desktop with their own work account, and Claude reaches only what each member can already open.
>
> For a system of your own, select Add connector on the Connectors card. Name it, enter the server's address, and choose how Claude authenticates.
>
> Discover tools asks the server which tools it offers. If the server cannot be reached from your browser, add tool names by hand on the next step.
>
> Under Apply to, choose the products that receive it, here Claude Desktop only. Under Tool policy, switch off any tool you do not want, then save the connector. Members are still asked before Claude uses an allowed tool.
>
> On the Plugins card, select Add plugins and drop the plugin's file. Check the preview, choose how members get the plugin, and add it.
>
> You do not need to push anything. Claude Desktop picks up the connector and the plugin when it next checks for changes.
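
Apply to, Tool policy, and the member's approval act as three checks in sequence. The sketch below models that order; the tool names, outcome labels, and functions are hypothetical.

```python
from dataclasses import dataclass


@dataclass
class Connector:
    products: set[str]      # Products chosen under Apply to.
    tools: dict[str, bool]  # Tool policy: True means the tool is switched on.


def decide(connector: Connector, product: str, tool: str) -> str:
    """Return what happens when Claude tries to use a tool in a product."""
    if product not in connector.products:
        return "not available"
    if not connector.tools[tool]:
        return "blocked"
    return "ask the member"  # Allowed tools still need the member's approval.


records = Connector(
    products={"Claude Desktop"},
    tools={"search_records": True, "delete_record": False},  # Hypothetical tools.
)
print(decide(records, "Claude Desktop", "search_records"))  # ask the member
print(decide(records, "Claude Desktop", "delete_record"))   # blocked
```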

### Pilot Claude Desktop on one machine

Connecting one copy of Claude Desktop to Claude for Government with the bootstrap address, signing in, and exporting the configuration for your fleet. Read more: [Configure a single machine](/docs/government/deploy-desktop/configure#configure-a-single-machine).

Video: Pilot Claude Desktop on one machine (1 min 48 s). Narrated with an AI-generated voice, with on-screen captions.

> **Transcript**
>
> A fresh install connects to claude.ai. The bootstrap address points it at Claude for Government. Your agency's settings arrive at sign-in.
>
> First confirm that your test account has a seat tier, the device can reach Claude for Government, and you have administrator rights.
>
> Open the app without signing in. Turn on Developer Mode from the Help menu. Then, from the Developer menu, open Configure Third-Party Inference.
>
> In the configuration window, select Source and enter the bootstrap address. Leave the other settings as they are, and apply the changes.
>
> After the app restarts, choose Sign in with your organization. The app shows a pairing code, and you finish sign-in in your browser.
>
> Go back to Claude. If it asks you to confirm the account, check the email address and select Continue. Then a small window asks to apply settings. Confirm that the address it lists is on your Claude for Government host, and select Allow.
>
> For your fleet, reopen the configuration window, and use Export to make files for your management system.
>
> To check that your agency's settings reach the app, set a short Claude Desktop banner on the Config page. It should appear in the app after sign-in.
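
Confirming that an address is on your host means comparing the whole host name, not looking for a familiar string. A minimal sketch, assuming an HTTPS address and an exact host match; `claude.agency.example` is a placeholder for your own Claude for Government host.

```python
from urllib.parse import urlsplit

EXPECTED_HOST = "claude.agency.example"  # Placeholder: use your own host.


def is_on_host(address: str, expected_host: str = EXPECTED_HOST) -> bool:
    """Return True only for an HTTPS address whose host matches exactly."""
    parts = urlsplit(address)
    # Assumption: HTTPS is required. hostname is lowercased and excludes any
    # user info or port, so text before an "@" does not count as the host.
    return parts.scheme == "https" and parts.hostname == expected_host.lower()


print(is_on_host("https://claude.agency.example/gateway"))           # True
print(is_on_host("https://claude.agency.example.other.example/"))    # False
print(is_on_host("https://claude.agency.example@other.example/"))    # False
```

The last two addresses contain the expected name but point to a different host, so select Allow for neither.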

### Deploy to your fleet

Delivering the bootstrap address and the settings that keep the app on Claude for Government as device policy, installing the Windows package, enabling the **Virtual Machine Platform** feature that Cowork needs, allowing network access, and deciding on automatic updates. Read more: [Deploy to your fleet](/docs/government/deploy-desktop/configure#deploy-to-your-fleet).

Video: Deploy to your fleet (1 min 26 s). Narrated with an AI-generated voice, with on-screen captions.

> **Transcript**
>
> To deploy Claude Desktop to your fleet, push the required values, listed in the docs, as device policy. On macOS they go in a configuration profile, and on Windows in machine policy. Deliver them before the app, and note they carry no secrets.
>
> On Windows, deploy the MSIX package machine-wide. Anthropic publishes Intune scripts and an offline installer.
>
> Some of the app's features use a virtual machine. Before rollout, enable Virtual Machine Platform on each Windows device, and restart the device. To confirm that a hardware model can run the virtual machine, download the readiness check from the docs and run it on one device.
>
> Allow the app and browsers to reach the hosts listed in the docs.
>
> Decide on updates. If your agency distributes app updates itself, block automatic updates on the Config page, lock the setting, and add the profile key from the docs. Otherwise, leave updates on.
>
> With the configuration delivered first, users land directly on the organization sign-in screen. After a profile change, fully quit and reopen the app.
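
Before rollout, a quick connection test from one device can show whether the network allows the listed hosts. This is a hypothetical helper, not the readiness check from the docs. It assumes direct TCP access on port 443, so it does not test proxies or TLS inspection; pass it the hosts from the docs.

```python
import socket
import sys


def unreachable_hosts(hosts, port=443, timeout=5.0, connect=socket.create_connection):
    """Return the hosts that do not accept a TCP connection.

    Assumption: the hosts are reached directly on port 443, with no proxy.
    """
    failed = []
    for host in hosts:
        try:
            connect((host, port), timeout).close()
        except OSError:  # Covers DNS failures, refusals, and timeouts.
            failed.append(host)
    return failed


if __name__ == "__main__":
    # Host names come from the command line.
    for host in unreachable_hosts(sys.argv[1:]):
        print(f"cannot reach {host}")
```

For example, save it as `check_hosts.py` (a name of your choice) and run `python check_hosts.py` followed by the host names. No output means every host accepted a connection.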

### Verify a managed device and spot common failures

What a correctly managed device shows, and the usual causes of an empty model picker, a missing organization sign-in, a repeated settings prompt, a blocked Microsoft sign-in, and an expired session. Read more: [Confirm it worked](/docs/government/deploy-desktop/configure#confirm-it-worked) and [Troubleshooting](/docs/government/deploy-desktop/configure#troubleshooting).

Video: Verify a managed device and spot common failures (1 min 35 s). Narrated with an AI-generated voice, with on-screen captions.

> **Transcript**
>
> On a managed device, check that the sign-in screen offers Sign in with your organization and hides the claude.ai option. A diagnostic report, from the Help menu, shows the configuration that the app loaded.
>
> Sign in as a test user with a seat tier. Send a message. Claude should reply, the model picker should list that user's models, and any banner you set on the Config page should appear.
>
> If the picker is empty, nothing is wrong with the device's configuration. Have an organization owner check the user's seat tier and its models. Then restart Claude Desktop.
>
> If Sign in with your organization is missing, the configuration did not reach the app. Confirm delivery in your management console, check the diagnostic report, fix what you find, then fully quit and reopen the app.
>
> If the app asks to apply settings at every launch, have the user check the Gateway base URL and select Allow only if it is on your Claude for Government host. To stop the prompt across your fleet, deliver the bootstrap address machine-wide.
>
> If sign-in stops at a Microsoft page titled You cannot access this right now, a Conditional Access policy blocked it. Your identity team resolves that. Nothing in the app or the portal changes it.
>
> If the app says Your session has expired, that is expected after the idle timeout your tenant sets. Signing in again reconnects the app.
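
A help desk could keep these failures as a lookup from symptom to owner and first action. The sketch below restates the transcript; the symptom keys, the `triage` function, the "IT administrator" assignments, and the fallback for unknown symptoms are assumptions.

```python
# Hypothetical symptom keys mapped to (who acts, first action).
TRIAGE = {
    "empty model picker": (
        "organization owner",
        "check the seat tier and its models, then restart Claude Desktop",
    ),
    "no organization sign-in": (
        "IT administrator",  # Assumption: whoever runs the management console.
        "confirm delivery, check the diagnostic report, then quit and reopen the app",
    ),
    "settings prompt at every launch": (
        "member",
        "check the Gateway base URL and select Allow only if it is on your Claude for Government host",
    ),
    "microsoft access blocked": (
        "identity team",
        "resolve the Conditional Access policy block",
    ),
    "session expired": ("member", "sign in again"),
}


def triage(symptom: str) -> tuple[str, str]:
    """Return (owner, action), ignoring case and surrounding spaces."""
    # Assumption: unknown symptoms start with the diagnostic report.
    fallback = ("IT administrator", "review the diagnostic report")
    return TRIAGE.get(symptom.strip().lower(), fallback)


print(triage("Session expired"))  # ('member', 'sign in again')
```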

## Optional features

This video covers a feature that is off until you turn it on.

### Export and import between computers

Turning on the setting that lets members move their Claude Desktop data to another computer, who can turn it on, what members then see, and what to know first. Read more: [Turn on export and import between computers](/docs/government/config/settings#turn-on-export-and-import-between-computers) and [Move your data to another computer](/docs/government/desktop/import#move-your-data-to-another-computer).

Video: Export and import between computers (1 min 31 s). Narrated with an AI-generated voice, with on-screen captions.

> **Transcript**
>
> You can let members move their Claude Desktop data to a new computer. They export a zip file, then import it there. The file holds data such as chats, Cowork tasks, files, projects, and memory. The setting is off by default.
>
> Open the admin portal in your web browser, not in Claude Desktop, and go to Settings, then Config, then Product availability. Open the setting named Export and import between computers. Turn the switch on, and select Save changes.
>
> A tenant administrator can set it for the whole tenant, and can lock it. An organization owner can set it for their own organization. Either one can set it for a single directory group.
>
> In a member's Claude Desktop, the Import and export page has no Export button while the setting is off. With it on, the button appears.
>
> You do not need to push anything to devices. Claude Desktop checks for changes at launch and while it runs.
>
> Before you turn it on, know that the zip file is not encrypted, and members choose where to save it. The file carries your tenant's ID as a label, and the import checks it against the tenant that the member is signed in to.
>
> Both computers need an up-to-date Claude Desktop and the same operating system. The zip file does not pass through the Claude for Government service.
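
The conditions for a move can be collected into a pre-move checklist. This is a sketch, not the app's import code: the `Computer` fields, tenant IDs, and messages are hypothetical, and it assumes that the file's label is the ID of the tenant the old computer was signed in to.

```python
from dataclasses import dataclass


@dataclass
class Computer:
    os: str
    app_up_to_date: bool
    tenant_id: str  # Tenant the member is signed in to.


def move_blockers(setting_on: bool, old: Computer, new: Computer) -> list[str]:
    """List what would stop an export on `old` and an import on `new`."""
    blockers = []
    if not setting_on:
        blockers.append("setting is off, so there is no Export button")
    if not (old.app_up_to_date and new.app_up_to_date):
        blockers.append("update Claude Desktop on both computers")
    if old.os != new.os:
        blockers.append("operating systems differ")
    # Assumption: the file's label is the old computer's tenant ID.
    if old.tenant_id != new.tenant_id:
        blockers.append("tenant ID does not match the signed-in tenant")
    return blockers


old = Computer("Windows", True, "tenant-1")  # Hypothetical tenant IDs.
new = Computer("macOS", True, "tenant-1")
print(move_blockers(True, old, new))  # ['operating systems differ']
```

The tenant ID is a label checked at import, not encryption, so anyone who obtains the zip file can still read its contents.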